# Best practices for skill creators
Source: https://agentskills.io/skill-creation/best-practices

How to write skills that are well-scoped and calibrated to the task.

## Start from real expertise

A common pitfall is asking an LLM to generate a skill from its general training knowledge alone, without domain-specific context. The result is vague, generic procedures ("handle errors appropriately," "follow best practices for authentication") rather than the specific API patterns, edge cases, and project conventions that make a skill valuable.

Effective skills are grounded in real expertise, so feed domain-specific context into the creation process from the start.

### Extract from a hands-on task

Complete a real task in conversation with an agent, providing context, corrections, and preferences along the way. Then extract the reusable pattern into a skill. Pay attention to:

* **Steps that worked** — the sequence of actions that led to success
* **Corrections you made** — places where you steered the agent's approach (e.g., "use library X instead of Y," "check for edge case Z")
* **Input/output formats** — what the data looked like going in and coming out
* **Context you provided** — project-specific facts, conventions, or constraints the agent didn't already know

### Synthesize from existing project artifacts

When you have a body of existing knowledge, you can feed it into an LLM and ask it to synthesize a skill. A data-pipeline skill built from your team's actual incident reports and runbooks is likely to outperform one built from a generic "data engineering best practices" article, because it captures *your* schemas, failure modes, and recovery procedures. Use project-specific material, not generic references.

Good source material includes:

* Internal documentation, runbooks, and style guides
* API specifications, schemas, and configuration files
* Code review comments and issue trackers (capture recurring concerns and reviewer expectations)
* Version control history, especially patches and fixes (reveals patterns through what actually changed)
* Real-world failure cases and their resolutions
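
One way to hand this material to an LLM is to concatenate it into a single document, with each piece labeled by its path so the model can tell a runbook from a schema. A minimal sketch, in which the directory layout and the `bundle_sources` helper are hypothetical:

```python
from pathlib import Path

# Hypothetical layout: adjust these globs to match your own repository.
SOURCE_GLOBS = ["docs/runbooks/*.md", "docs/incidents/*.md", "schemas/*.yaml"]


def bundle_sources(root, globs=SOURCE_GLOBS):
    """Concatenate matching files, each under a header naming its path."""
    root = Path(root)
    sections = []
    for pattern in globs:
        # Sort so repeated runs produce the same bundle.
        for path in sorted(root.glob(pattern)):
            label = path.relative_to(root).as_posix()
            text = path.read_text(encoding="utf-8").strip()
            sections.append(f"=== {label} ===\n{text}")
    return "\n\n".join(sections)
```

Review the bundle for secrets and personal data before sending it anywhere.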

## Refine with real execution

The first draft of a skill usually needs refinement. Run the skill against real tasks, then feed all of the results, not just the failures, back into the creation process. Ask: What triggered false positives? What was missed? What could be cut?

Even a single pass of execute-then-revise noticeably improves quality, and complex domains often benefit from several.
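
If you record a few facts about each run, the three questions reduce to set differences. This is a rough sketch, assuming you label each run by hand; the `Run` fields and the sample data are hypothetical:

```python
from dataclasses import dataclass


@dataclass
class Run:
    """Hypothetical record of one real task, labeled by a reviewer."""
    task: str
    expected: set       # findings the reviewer wanted
    reported: set       # findings the agent produced
    sections_used: set  # SKILL.md sections the trace relied on


def review(runs, skill_sections):
    """Summarize false positives, misses, and sections no run used."""
    used = set().union(*(run.sections_used for run in runs))
    return {
        "false_positives": {
            r.task: sorted(r.reported - r.expected)
            for r in runs if r.reported - r.expected
        },
        "missed": {
            r.task: sorted(r.expected - r.reported)
            for r in runs if r.expected - r.reported
        },
        "cut_candidates": sorted(set(skill_sections) - used),
    }


runs = [
    Run("pr-1", {"sqli"}, {"sqli", "style"}, {"Queries"}),
    Run("pr-2", {"race"}, set(), {"Queries"}),
]
summary = review(runs, ["Queries", "History"])
print(summary["cut_candidates"])  # ['History']
```

Successful runs matter here too: they are the evidence that a section is in use and should stay.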

> [!TIP]
>
> Read agent execution traces, not just final outputs. If the agent wastes time on unproductive steps, common causes include:
>
> * Instructions that are too vague (the agent tries several approaches before finding one that works)
> * Instructions that don't apply to the current task (the agent follows them anyway)
> * Too many options presented without a clear default

For a more structured approach to iteration, including test cases, assertions, and grading, see [Evaluating skill output quality](/skill-creation/evaluating-skills).

## Spending context wisely

Once a skill activates, its full `SKILL.md` body loads into the agent's context window alongside conversation history, system context, and other active skills. Every token in your skill competes for the agent's attention with everything else in that window.

### Add what the agent lacks, omit what it knows

Focus on what the agent *wouldn't* know without your skill: project-specific conventions, domain-specific procedures, non-obvious edge cases, and the particular tools or APIs to use. You don't need to explain what a PDF is, how HTTP works, or what a database migration does.

````markdown
<!-- Too verbose — the agent already knows what PDFs are -->
## Extract PDF text

PDF (Portable Document Format) files are a common file format that contains
text, images, and other content. To extract text from a PDF, you'll need to
use a library. pdfplumber is recommended because it handles most cases well.

<!-- Better — jumps straight to what the agent wouldn't know on its own -->
## Extract PDF text

Use pdfplumber for text extraction. For scanned documents, fall back to
pdf2image with pytesseract.

```python
import pdfplumber

with pdfplumber.open("file.pdf") as pdf:
    text = pdf.pages[0].extract_text()
```
````

For each piece of content, ask: "Would the agent get this wrong without this instruction?" If the answer is no, cut it. If you're unsure, test it. And if the agent already handles the entire task well without the skill, the skill may not be adding value. See [Evaluating skill output quality](/skill-creation/evaluating-skills) for how to test this systematically.
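
One simple test is leave-one-out ablation: drop a section, rerun the tasks, and see whether anything gets worse. The sketch below assumes a hypothetical `run_task(skill, task)` callable that runs your agent and returns whether the output passed; a stub stands in for it here:

```python
def pass_count(sections, tasks, run_task):
    """Count the tasks that pass with the given sections loaded."""
    skill = "\n\n".join(sections)
    return sum(run_task(skill, task) for task in tasks)


def removable_sections(sections, tasks, run_task):
    """Return sections whose removal does not lower the pass count."""
    baseline = pass_count(sections, tasks, run_task)
    removable = []
    for i, section in enumerate(sections):
        trimmed = sections[:i] + sections[i + 1:]
        if pass_count(trimmed, tasks, run_task) >= baseline:
            removable.append(section)
    return removable


def stub_run_task(skill, task):
    """Hypothetical stand-in: scanned files pass only if OCR is mentioned."""
    return task != "scanned" or "pytesseract" in skill


sections = [
    "PDFs contain text and images.",
    "For scanned documents, use pytesseract.",
]
print(removable_sections(sections, ["digital", "scanned"], stub_run_task))
# ['PDFs contain text and images.']
```

Real agent runs vary, so repeat each task several times. Cut one section at a time, since two sections that say the same thing will each look removable on their own.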

### Design coherent units

Deciding what a skill should cover is like deciding what a function should do: you want it to encapsulate a coherent unit of work that composes well with other skills. Skills scoped too narrowly force multiple skills to load for a single task, risking overhead and conflicting instructions. Skills scoped too broadly become hard to activate precisely. A skill for querying a database and formatting the results may be one coherent unit, while a skill that also covers database administration is probably trying to do too much.

### Aim for moderate detail

Overly comprehensive skills can hurt more than they help: the agent struggles to extract what's relevant and may follow instructions that don't apply to the current task down unproductive paths. Concise, stepwise guidance with a working example tends to outperform exhaustive documentation. When you find yourself covering every edge case, consider whether most are better left to the agent's own judgment.

### Structure large skills with progressive disclosure

The [specification](/specification#progressive-disclosure) recommends keeping `SKILL.md` under 500 lines and 5,000 tokens — just the core instructions the agent needs on every run. When a skill legitimately needs more content, move detailed reference material to separate files in `references/` or similar directories.

Tell the agent *when* to load each file. "Read `references/api-errors.md` if the API returns a non-200 status code" is more useful than a generic "see references/ for details." This lets the agent load context on demand rather than up front, which is how [progressive disclosure](/specification#progressive-disclosure) is designed to work.
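
Both guidelines can be spot-checked with a small lint. In this sketch, the limits come from the specification, while the four-characters-per-token estimate, the list of condition words, and the `lint_skill` name are assumptions:

```python
import re

MAX_LINES = 500
MAX_TOKENS = 5_000
CHARS_PER_TOKEN = 4  # Assumption: rough estimate, not a real tokenizer

# Assumption: words that usually signal a load condition
CONDITION = re.compile(r"\b(if|when|before|after)\b", re.IGNORECASE)


def lint_skill(text):
    """Return warnings about size and unconditional reference pointers."""
    warnings = []
    lines = text.splitlines()
    if len(lines) >= MAX_LINES:
        warnings.append(f"{len(lines)} lines; aim for under {MAX_LINES}")
    tokens = len(text) // CHARS_PER_TOKEN
    if tokens >= MAX_TOKENS:
        warnings.append(f"about {tokens} tokens; aim for under {MAX_TOKENS}")
    for number, line in enumerate(lines, start=1):
        if "references/" in line and not CONDITION.search(line):
            warnings.append(f"line {number}: say when to load this reference")
    return warnings


print(lint_skill("see references/ for details."))
# ['line 1: say when to load this reference']
```

The reference check looks at one line at a time, so a condition that wraps onto the next line will produce a false warning.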

## Calibrating control

Not every part of a skill needs the same level of prescriptiveness. Match the specificity of your instructions to the fragility of the task.

### Match specificity to fragility

**Give the agent freedom** when multiple approaches are valid and the task tolerates variation. For flexible instructions, explaining *why* can be more effective than rigid directives — an agent that understands the purpose behind an instruction makes better context-dependent decisions. A code review skill can describe what to look for without prescribing exact steps:

```markdown
## Code review process

1. Check all database queries for SQL injection (use parameterized queries)
2. Verify authentication checks on every endpoint
3. Look for race conditions in concurrent code paths
4. Confirm error messages don't leak internal details
```

**Be prescriptive** when operations are fragile, consistency matters, or a specific sequence must be followed:

````markdown
## Database migration

Run exactly this sequence:

```bash
python scripts/migrate.py --verify --backup
```

Do not modify the command or add additional flags.
````

Most skills have a mix. Calibrate each part independently.

### Provide defaults, not menus

When multiple tools or approaches could work, pick a default and mention alternatives briefly rather than presenting them as equal options.

````markdown
<!-- Too many options -->
You can use pypdf, pdfplumber, PyMuPDF, or pdf2image...

<!-- Clear default with escape hatch -->
Use pdfplumber for text extraction:

```python
import pdfplumber
```

For scanned PDFs requiring OCR, use pdf2image with pytesseract instead.
````
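
The same default-plus-escape-hatch shape can live in a script, so the agent has no choice to make at all. A minimal sketch, assuming that very little extracted text means the PDF is scanned; the function names and the `min_chars` threshold are hypothetical:

```python
def extract_with_pdfplumber(path):
    """Default path: read the embedded text layer."""
    import pdfplumber  # Imported lazily so only the path in use is required

    with pdfplumber.open(path) as pdf:
        return "\n".join(page.extract_text() or "" for page in pdf.pages)


def extract_with_ocr(path):
    """Escape hatch: render each page to an image and run OCR on it."""
    import pytesseract
    from pdf2image import convert_from_path

    pages = convert_from_path(path)
    return "\n".join(pytesseract.image_to_string(page) for page in pages)


def extract_text(path, default=extract_with_pdfplumber,
                 fallback=extract_with_ocr, min_chars=20):
    """Try the default; fall back only when it yields almost nothing."""
    text = default(path)
    # Assumption: fewer than min_chars characters suggests a scanned PDF.
    if len(text.strip()) >= min_chars:
        return text
    return fallback(path)
```

Calling `extract_text("file.pdf")` runs OCR only when the default comes back nearly empty. The OCR path also needs the Poppler and Tesseract binaries installed.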

### Favor procedures over declarations

A skill should teach the agent *how to approach* a class of problems, not *what to produce* for a specific instance. Compare:

```markdown
<!-- Specific answer — only useful for this exact task -->
Join the `orders` table to `customers` on `customer_id`, filter where
`region = 'EMEA'`, and sum the `amount` column.

<!-- Reusable method — works for any analytical query -->
1. Read the schema from `references/schema.yaml` to find relevant tables
2. Join tables using the `_id` foreign key convention
3. Apply any filters from the user's request as WHERE clauses
4. Aggregate numeric columns as needed and format as a markdown table
```

This doesn't mean skills can't include specific details — output format templates (see [Templates for output format](#templates-for-output-format)), constraints like "never output PII," and tool-specific instructions are all valuable. The point is that the *approach* should generalize even when individual details are specific.
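
To see how the reusable method covers the specific case, here is a rough sketch of its four steps in code. The `SCHEMA` dict stands in for `references/schema.yaml`; the `order_id` column, helper names, and sample rows are hypothetical, and only equality filters and sums are handled:

```python
import sqlite3

# Step 1: hypothetical stand-in for references/schema.yaml
SCHEMA = {
    "orders": ["order_id", "customer_id", "amount"],
    "customers": ["customer_id", "region"],
}


def join_key(left, right):
    """Step 2: find the single shared column that ends in _id."""
    shared = [c for c in SCHEMA[left] if c in SCHEMA[right] and c.endswith("_id")]
    if len(shared) != 1:
        raise ValueError(f"expected one join key, found {shared}")
    return shared[0]


def sum_as_markdown(conn, left, right, measure, filters):
    """Steps 3 and 4: filter, aggregate, and format as a markdown table."""
    # Identifiers cannot be bound as parameters, so check them against the schema.
    unknown = ({measure} | set(filters)) - set(SCHEMA[left]) - set(SCHEMA[right])
    if unknown:
        raise ValueError(f"unknown columns: {sorted(unknown)}")
    where = " AND ".join(f"{column} = ?" for column in filters) or "1 = 1"
    sql = (f"SELECT SUM({measure}) FROM {left} JOIN {right} "
           f"USING ({join_key(left, right)}) WHERE {where}")
    total = conn.execute(sql, list(filters.values())).fetchone()[0]
    return f"| {measure} |\n| --- |\n| {total} |"


conn = sqlite3.connect(":memory:")
conn.executescript("""
CREATE TABLE orders (order_id INTEGER, customer_id INTEGER, amount INTEGER);
CREATE TABLE customers (customer_id INTEGER, region TEXT);
INSERT INTO orders VALUES (1, 1, 100), (2, 2, 50), (3, 1, 25);
INSERT INTO customers VALUES (1, 'EMEA'), (2, 'APAC');
""")
print(sum_as_markdown(conn, "orders", "customers", "amount", {"region": "EMEA"}))
```

The EMEA query is now just one set of arguments; a different region needs no new instructions.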

## Patterns for effective instructions

These are reusable techniques for structuring skill content. Not every skill needs all of them — use the ones that fit your task.

### Gotchas sections

The highest-value content in many skills is a list of gotchas: environment-specific facts that defy reasonable assumptions. These aren't general advice ("handle errors appropriately") but concrete corrections to mistakes the agent will make unless told otherwise:

```markdown
## Gotchas

- The `users` table uses soft deletes. Queries must include
  `WHERE deleted_at IS NULL` or results will include deactivated accounts.
- The user ID is `user_id` in the database, `uid` in the auth service,
  and `accountId` in the billing API. All three refer to the same value.
- The `/health` endpoint returns 200 as long as the web server is running,
  even if the database connection is down. Use `/ready` to check full
  service health.
```
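
The soft-delete gotcha shows why these facts are worth writing down: the naive query runs without error and returns a plausible but wrong number. A small illustration, using an in-memory SQLite table with made-up rows:

```python
import sqlite3

conn = sqlite3.connect(":memory:")
conn.execute("CREATE TABLE users (user_id INTEGER, deleted_at TEXT)")
# Hypothetical data: user 3 has been soft-deleted.
conn.executemany(
    "INSERT INTO users VALUES (?, ?)",
    [(1, None), (2, None), (3, "2024-01-15")],
)

# Without the gotcha: counts the deactivated account, raises no error.
naive = conn.execute("SELECT COUNT(*) FROM users").fetchone()[0]

# With the gotcha: counts active accounts only.
active = conn.execute(
    "SELECT COUNT(*) FROM users WHERE deleted_at IS NULL"
).fetchone()[0]

print(naive, active)  # 3 2
```

Because nothing fails, the agent gets no signal to go looking for a fix.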

Keep gotchas in `SKILL.md`, where the agent reads them before encountering the situation. A separate reference file works if you tell the agent when to load it, but for non-obvious issues the agent may not recognize that the trigger has occurred.

> [!TIP]
>
> When an agent makes a mistake you have to correct, add the correction to the gotchas section. This is one of the most direct ways to improve a skill iteratively (see [Refine with real execution](#refine-with-real-execution)).

### Templates for output format

When you need the agent to produce output in a specific format, provide a template. This is more reliable than describing the format in prose, because agents pattern-match well against concrete structures. Short templates can live inline in `SKILL.md`; for longer templates, or templates only needed in certain cases, store them in `assets/` and reference them from `SKILL.md` so they only load when needed.

````markdown
## Report structure

Use this template, adapting sections as needed for the specific analysis:

```markdown
# [Analysis Title]

## Executive summary
[One-paragraph overview of key findings]

## Key findings
- Finding 1 with supporting data
- Finding 2 with supporting data

## Recommendations
1. Specific actionable recommendation
2. Specific actionable recommendation
```
````
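
A concrete template also makes the output easy to check. As a minimal sketch, the hypothetical helper below reports which of the template's second-level headings a report lacks:

```python
# Section names taken from the report template.
TEMPLATE_SECTIONS = ["Executive summary", "Key findings", "Recommendations"]


def missing_sections(report):
    """Return template sections that have no matching '## ' heading."""
    found = {
        line[3:].strip()
        for line in report.splitlines()
        if line.startswith("## ")
    }
    return [name for name in TEMPLATE_SECTIONS if name not in found]


draft = "# Q3 analysis\n\n## Executive summary\nText\n\n## Key findings\n- A\n"
print(missing_sections(draft))  # ['Recommendations']
```

Since this template allows sections to be adapted, treat the result as a prompt to double-check rather than a hard failure.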

### Checklists for multi-step workflows

An explicit checklist helps the agent track progress and avoid skipping steps, especially when steps have dependencies or validation gates.

```markdown
## Form processing workflow

Progress:
- [ ] Step 1: Analyze the form (run `scripts/analyze_form.py`)
- [ ] Step 2: Create field mapping (edit `fields.json`)
- [ ] Step 3: Validate mapping (run `scripts/validate_fields.py`)
- [ ] Step 4: Fill the form (run `scripts/fill_form.py`)
- [ ] Step 5: Verify output (run `scripts/verify_output.py`)
```
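
Because the checklist has a fixed shape, progress can be read back mechanically. The sketch below assumes the steps are strictly sequential and that finished items are marked `[x]`; `next_step` is a hypothetical helper:

```python
import re

ITEM = re.compile(r"^- \[( |x)\] (.+)$", re.MULTILINE | re.IGNORECASE)


def next_step(checklist):
    """Return the first unchecked step, or None when all steps are done."""
    pending = None
    for mark, step in ITEM.findall(checklist):
        done = mark != " "
        if not done and pending is None:
            pending = step
        elif done and pending is not None:
            # Assumption: steps are sequential, so this means one was skipped.
            raise ValueError(f"'{step}' is checked but '{pending}' was skipped")
    return pending


progress = """\
- [x] Step 1: Analyze the form
- [ ] Step 2: Create field mapping
- [ ] Step 3: Validate mapping
"""
print(next_step(progress))  # Step 2: Create field mapping
```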

### Validation loops

Instruct the agent to validate its own work before moving on. The pattern is: do the work, run a validator (a script, a reference checklist, or a self-check), fix any issues, and repeat until validation passes.

```markdown
## Editing workflow

1. Make your edits
2. Run validation: `python scripts/validate.py output/`
3. If validation fails:
   - Review the error message
   - Fix the issues
   - Run validation again
4. Only proceed when validation passes
```

A reference document can also serve as the validator: instruct the agent to check its work against the reference before finalizing.
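
Whatever plays the validator, the control flow is the same. A minimal sketch, in which the `validate` and `fix` callables, the toy whitespace check, and the cap on attempts are assumptions added for illustration:

```python
def until_valid(work, validate, fix, max_fixes=5):
    """Validate, fix, and repeat; return only work that has passed."""
    errors = validate(work)
    # Assumption: cap the attempts so an unfixable error cannot loop forever.
    for _ in range(max_fixes):
        if not errors:
            break
        work = fix(work, errors)
        errors = validate(work)  # Always re-validate after a fix
    if errors:
        raise RuntimeError(f"still failing after {max_fixes} fixes: {errors}")
    return work


def find_trailing_space(lines):
    """Toy validator: indexes of lines that end in whitespace."""
    return [i for i, line in enumerate(lines) if line != line.rstrip()]


def fix_first(lines, errors):
    """Toy fixer: repairs only the first reported line on each pass."""
    fixed = list(lines)
    fixed[errors[0]] = fixed[errors[0]].rstrip()
    return fixed


print(until_valid(["title ", "body", "end "], find_trailing_space, fix_first))
# ['title', 'body', 'end']
```

The skill-text equivalent of the cap is a line such as "if validation still fails after several attempts, stop and report the errors."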

### Plan-validate-execute

For batch or destructive operations, have the agent create an intermediate plan in a structured format, validate it against a source of truth, and only then execute.

```markdown
## PDF form filling

1. Extract form fields: `python scripts/analyze_form.py input.pdf` → `form_fields.json`
   (lists every field name, type, and whether it's required)
2. Create `field_values.json` mapping each field name to its intended value
3. Validate: `python scripts/validate_fields.py form_fields.json field_values.json`
   (checks that every field name exists in the form, types are compatible, and
   required fields aren't missing)
4. If validation fails, revise `field_values.json` and re-validate
5. Fill the form: `python scripts/fill_form.py input.pdf field_values.json output.pdf`
```

The key ingredient is step 3: a validation script that checks the plan (`field_values.json`) against the source of truth (`form_fields.json`). Errors like `Field 'signature_date' not found; available fields: customer_name, order_total, signature_date_signed` give the agent enough information to self-correct.
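
The core of such a script might look like the sketch below, which covers the three checks listed in step 3. The JSON shapes (a list of `name`/`type`/`required` records, and a name-to-value mapping), the type names, and the sample values are assumptions:

```python
# Assumption: field type names and the Python types they accept
TYPES = {"text": str, "number": (int, float), "checkbox": bool}


def validate_fields(form_fields, field_values):
    """Check the plan against the form; return actionable error messages."""
    errors = []
    fields = {field["name"]: field for field in form_fields}
    available = ", ".join(fields)
    for name, value in field_values.items():
        if name not in fields:
            # Listing valid names lets the agent correct itself.
            errors.append(f"Field '{name}' not found; available fields: {available}")
            continue
        kind = fields[name]["type"]
        # bool is a subclass of int, so reject it outside checkbox fields.
        stray_bool = isinstance(value, bool) and kind != "checkbox"
        if stray_bool or not isinstance(value, TYPES[kind]):
            errors.append(f"Field '{name}' expects {kind}, got {type(value).__name__}")
    for name, field in fields.items():
        if field["required"] and name not in field_values:
            errors.append(f"Required field '{name}' is missing")
    return errors


form_fields = [
    {"name": "customer_name", "type": "text", "required": True},
    {"name": "order_total", "type": "number", "required": True},
    {"name": "signature_date_signed", "type": "text", "required": False},
]
plan = {"customer_name": "Ada", "order_total": "12", "signature_date": "2024-01-15"}
for error in validate_fields(form_fields, plan):
    print(error)
```

Collecting every error instead of stopping at the first lets the agent fix the whole plan in one revision.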

### Bundling reusable scripts

When [iterating on a skill](/skill-creation/evaluating-skills), compare the agent's execution traces across test cases. If you notice the agent independently reinventing the same logic each run — building charts, parsing a specific format, validating output — that's a signal to write a tested script once and bundle it in `scripts/`.
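
One way to spot these candidates is to label the ad hoc code the agent wrote in each trace and count how many traces share a label. A rough sketch, in which the labels, the sample traces, and the "more than half" threshold are assumptions:

```python
from collections import Counter


def bundling_candidates(traces, min_share=0.5):
    """Return labels that appear in more than min_share of the traces."""
    # set() counts a label once per trace, even if the agent retried it.
    counts = Counter(label for trace in traces for label in set(trace))
    return sorted(
        label for label, n in counts.items() if n / len(traces) > min_share
    )


# Hypothetical labels for code the agent wrote in three test cases
traces = [
    ["parse csv", "build chart"],
    ["parse csv", "build chart", "parse csv"],
    ["parse csv", "rename columns"],
]
print(bundling_candidates(traces))  # ['build chart', 'parse csv']
```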

For more on designing and bundling scripts, see [Using scripts in skills](/skill-creation/using-scripts).

## Next steps

Once you have a working skill, two guides can help you refine it further:

* **[Evaluating skill output quality](/skill-creation/evaluating-skills)** — Set up test cases, grade results, and iterate systematically.
* **[Optimizing skill descriptions](/skill-creation/optimizing-descriptions)** — Test and improve your skill's `description` field so it triggers on the right prompts.