# Evaluating skill output quality
Source: https://agentskills.io/skill-creation/evaluating-skills

How to test whether your skill produces good outputs using eval-driven iteration.

You wrote a skill, tried it on a prompt, and it seemed to work. But does it work reliably across varied prompts and edge cases, and does it do better than no skill at all? Running structured evaluations (evals) answers these questions and gives you a feedback loop for improving the skill systematically.

## Designing test cases

A test case has three parts:

* **Prompt**: a realistic user message — the kind of thing someone would actually type.
* **Expected output**: a human-readable description of what success looks like.
* **Input files** (optional): files the skill needs to work with.

Store test cases in `evals/evals.json` inside your skill directory:

```json evals/evals.json
{
  "skill_name": "csv-analyzer",
  "evals": [
    {
      "id": 1,
      "prompt": "I have a CSV of monthly sales data in data/sales_2025.csv. Can you find the top 3 months by revenue and make a bar chart?",
      "expected_output": "A bar chart image showing the top 3 months by revenue, with labeled axes and values.",
      "files": ["evals/files/sales_2025.csv"]
    },
    {
      "id": 2,
      "prompt": "there's a csv in my downloads called customers.csv, some rows have missing emails — can you clean it up and tell me how many were missing?",
      "expected_output": "A cleaned CSV with missing emails handled, plus a count of how many were missing.",
      "files": ["evals/files/customers.csv"]
    }
  ]
}
```
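
A typo in this file can waste a whole round of runs, so it may be worth checking it first. The following is a minimal sketch, assuming `id`, `prompt`, and `expected_output` are required and that paths in `files` are relative to the skill directory; `check_evals` is a hypothetical helper name.

```python
import json
import tempfile
from pathlib import Path

# Assumption: these fields are required; "files" is optional.
REQUIRED = ("id", "prompt", "expected_output")


def check_evals(skill_dir: Path) -> list[str]:
    """Hypothetical helper: list the problems found in evals/evals.json."""
    data = json.loads((skill_dir / "evals" / "evals.json").read_text(encoding="utf-8"))
    problems, seen = [], set()
    for case in data.get("evals", []):
        case_id = case.get("id")
        problems += [f"eval {case_id}: missing {key}" for key in REQUIRED if key not in case]
        if case_id in seen:
            problems.append(f"eval {case_id}: duplicate id")
        seen.add(case_id)
        # Assumption: input paths are relative to the skill directory.
        for rel in case.get("files", []):
            if not (skill_dir / rel).is_file():
                problems.append(f"eval {case_id}: input not found: {rel}")
    return problems


# Demo: a test case with no expected_output and an input file that doesn't exist.
with tempfile.TemporaryDirectory() as tmp:
    skill = Path(tmp)
    (skill / "evals").mkdir()
    bad_case = {"id": 1, "prompt": "clean this csv", "files": ["evals/files/customers.csv"]}
    (skill / "evals" / "evals.json").write_text(json.dumps({"evals": [bad_case]}), encoding="utf-8")
    found = check_evals(skill)

print(found)
```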

**Tips for writing good test prompts:**

* **Start with 2-3 test cases.** Don't over-invest before you've seen your first round of results. You can expand the set later.
* **Vary the prompts.** Use different phrasings, levels of detail, and formality. Some prompts should be casual ("hey can you clean up this csv"), others precise ("Parse the CSV at data/input.csv, drop rows where column B is null, and write the result to data/output.csv").
* **Cover edge cases.** Include at least one prompt that tests a boundary condition — a malformed input, an unusual request, or a case where the skill's instructions might be ambiguous.
* **Use realistic context.** Real users mention file paths, column names, and personal context. Prompts like "process this data" are too vague to test anything useful.

Don't define specific pass/fail checks yet; write only the prompts and expected outputs. You'll add detailed checks (called assertions) after you see what the first run produces.

## Running evals

The core pattern is to run each test case twice: once **with the skill** and once **without it** (or with a previous version). This gives you a baseline to compare against.

### Workspace structure

Organize eval results in a workspace directory alongside your skill directory. Each pass through the full eval loop gets its own `iteration-N/` directory. Within that, each test case gets an eval directory with `with_skill/` and `without_skill/` subdirectories:

```
csv-analyzer/
├── SKILL.md
└── evals/
    ├── evals.json
    └── files/                 # Input files referenced by evals.json
csv-analyzer-workspace/
└── iteration-1/
    ├── eval-top-months-chart/
    │   ├── with_skill/
    │   │   ├── outputs/       # Files produced by the run
    │   │   ├── timing.json    # Tokens and duration
    │   │   └── grading.json   # Assertion results
    │   └── without_skill/
    │       ├── outputs/
    │       ├── timing.json
    │       └── grading.json
    ├── eval-clean-missing-emails/
    │   ├── with_skill/
    │   │   ├── outputs/
    │   │   ├── timing.json
    │   │   └── grading.json
    │   └── without_skill/
    │       ├── outputs/
    │       ├── timing.json
    │       └── grading.json
    └── benchmark.json         # Aggregated statistics
```

The main file you author by hand is `evals/evals.json`. The other JSON files (`grading.json`, `timing.json`, `benchmark.json`) are produced during the eval process — by the agent, by scripts, or by you.
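
The directory layout is regular enough to generate. Here is one possible sketch; `scaffold_iteration` is a hypothetical helper, and choosing the short eval names yourself is an assumption, since `evals.json` only carries numeric ids.

```python
import tempfile
from pathlib import Path


def scaffold_iteration(workspace: Path, n: int, eval_names: list[str],
                       configs: tuple[str, ...] = ("with_skill", "without_skill")) -> Path:
    """Hypothetical helper: create iteration-<n>/eval-<name>/<config>/outputs/."""
    iteration = workspace / f"iteration-{n}"
    for name in eval_names:
        for config in configs:
            # No exist_ok: reusing an old outputs/ directory raises FileExistsError.
            (iteration / f"eval-{name}" / config / "outputs").mkdir(parents=True)
    return iteration


with tempfile.TemporaryDirectory() as tmp:
    root = scaffold_iteration(Path(tmp), 1, ["top-months-chart", "clean-missing-emails"])
    created = sorted(p.relative_to(root).as_posix() for p in root.glob("*/*/outputs"))

print("\n".join(created))
```

Failing on an existing directory is deliberate: it keeps files from an earlier pass from being graded as if they were new.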

### Spawning runs

Each eval run should start with a clean context — no leftover state from previous runs or from the skill development process. This ensures the agent follows only what the `SKILL.md` tells it. In environments that support subagents (Claude Code, for example), this isolation comes naturally: each child task starts fresh. Without subagents, use a separate session for each run.

For each run, provide:

* The skill path (or no skill for the baseline)
* The test prompt
* Any input files
* The output directory

Here's an example of the instructions you'd give the agent for a single with-skill run:

```
Execute this task:
- Skill path: /path/to/csv-analyzer
- Task: I have a CSV of monthly sales data in data/sales_2025.csv.
  Can you find the top 3 months by revenue and make a bar chart?
- Input files: evals/files/sales_2025.csv
- Save outputs to: csv-analyzer-workspace/iteration-1/eval-top-months-chart/with_skill/outputs/
```

For the baseline, use the same prompt but without the skill path, saving to `without_skill/outputs/`.
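
Generating both sets of instructions from one template helps ensure that the skill path and output directory are the only differences between the two runs. A minimal sketch, where `build_instructions` is a hypothetical helper that mirrors the format of the example instructions:

```python
from typing import Optional


def build_instructions(prompt: str, files: list[str], output_dir: str,
                       skill_path: Optional[str] = None) -> str:
    """Hypothetical helper: render run instructions; omit skill_path for the baseline."""
    lines = ["Execute this task:"]
    if skill_path is not None:
        lines.append(f"- Skill path: {skill_path}")
    lines.append(f"- Task: {prompt}")
    if files:
        lines.append(f"- Input files: {', '.join(files)}")
    lines.append(f"- Save outputs to: {output_dir}")
    return "\n".join(lines)


prompt = "Can you find the top 3 months by revenue and make a bar chart?"
files = ["evals/files/sales_2025.csv"]
eval_dir = "csv-analyzer-workspace/iteration-1/eval-top-months-chart"

# Same prompt and inputs for both runs; only the skill path and output directory change.
with_skill = build_instructions(prompt, files, f"{eval_dir}/with_skill/outputs/",
                                skill_path="/path/to/csv-analyzer")
baseline = build_instructions(prompt, files, f"{eval_dir}/without_skill/outputs/")

print(with_skill, baseline, sep="\n\n")
```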

When improving an existing skill, use the previous version as your baseline. Snapshot it before editing (`cp -r <skill-path> <workspace>/skill-snapshot/`), point the baseline run at the snapshot, and save to `old_skill/outputs/` instead of `without_skill/outputs/`.
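
If you script the workflow, the snapshot step might look like this sketch, which swaps `cp -r` for Python's `shutil.copytree`. The name `snapshot_skill` and the demo file contents are hypothetical.

```python
import shutil
import tempfile
from pathlib import Path


def snapshot_skill(skill_path: Path, workspace: Path) -> Path:
    """Hypothetical helper: freeze the current skill as the baseline version."""
    dest = workspace / "skill-snapshot"
    # copytree creates missing parent directories and raises FileExistsError
    # if dest already exists, so an earlier snapshot is never overwritten.
    shutil.copytree(skill_path, dest)
    return dest


with tempfile.TemporaryDirectory() as tmp:
    skill = Path(tmp) / "csv-analyzer"
    skill.mkdir()
    (skill / "SKILL.md").write_text("v1", encoding="utf-8")  # placeholder content

    workspace = Path(tmp) / "csv-analyzer-workspace"
    snapshot = snapshot_skill(skill, workspace)
    (skill / "SKILL.md").write_text("v2", encoding="utf-8")  # edit after the snapshot
    frozen = (snapshot / "SKILL.md").read_text(encoding="utf-8")

    try:
        snapshot_skill(skill, workspace)
        refused = False
    except FileExistsError:
        refused = True

print(frozen, refused)  # v1 True
```

The two approaches differ when the destination already exists: `cp -r` then copies the skill into a subdirectory of `skill-snapshot/`, which can leave the baseline pointing at a stale version.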

### Capturing timing data

Timing data shows how much time and how many tokens the skill costs relative to the baseline. A skill that dramatically improves output quality but triples token usage is a different trade-off from one that's both better and cheaper. When each run completes, record the token count and duration:

```json timing.json
{
  "total_tokens": 84852,
  "duration_ms": 23332
}
```

> [!TIP]
>
> In Claude Code, when a subagent task finishes, the [task completion notification](https://platform.claude.com/docs/en/agent-sdk/typescript#sdk-task-notification-message) includes `total_tokens` and `duration_ms`. Save these values immediately — they aren't persisted anywhere else.
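
If your environment doesn't report a duration, you can measure it around the run yourself. This sketch assumes a hypothetical `run` callable that executes one eval and returns its token count; how you obtain that count depends on your agent, and the value in the demo is a placeholder.

```python
import json
import tempfile
import time
from pathlib import Path
from typing import Callable


def timed_run(run: Callable[[], int], run_dir: Path) -> dict:
    """Hypothetical helper: execute a run and write timing.json right away."""
    start = time.perf_counter()
    total_tokens = run()  # Assumption: run() returns the total token count.
    duration_ms = round((time.perf_counter() - start) * 1000)
    timing = {"total_tokens": total_tokens, "duration_ms": duration_ms}
    run_dir.mkdir(parents=True, exist_ok=True)
    (run_dir / "timing.json").write_text(json.dumps(timing, indent=2), encoding="utf-8")
    return timing


def fake_run() -> int:
    """Stand-in for a real agent run."""
    time.sleep(0.05)
    return 1200  # placeholder token count


with tempfile.TemporaryDirectory() as tmp:
    run_dir = Path(tmp) / "with_skill"
    timing = timed_run(fake_run, run_dir)
    saved = json.loads((run_dir / "timing.json").read_text(encoding="utf-8"))

print(saved)
```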

## Writing assertions

Assertions are verifiable statements about what the output should contain or achieve. Add them after you see your first round of outputs — you often don't know what "good" looks like until the skill has run.

Good assertions:

* `"The output file is valid JSON"` — programmatically verifiable.
* `"The bar chart has labeled axes"` — specific and observable.
* `"The report includes at least 3 recommendations"` — countable.

Weak assertions:

* `"The output is good"` — too vague to grade.
* `"The output uses exactly the phrase 'Total Revenue: $X'"` — too brittle; correct output with different wording would fail.

Not everything needs an assertion. Some qualities — writing style, visual design, whether the output "feels right" — are hard to decompose into pass/fail checks. These are better caught during [human review](#reviewing-results-with-a-human). Reserve assertions for things that can be checked objectively.

Add assertions to each test case in `evals/evals.json`:

```json evals/evals.json highlight={9-14}
{
  "skill_name": "csv-analyzer",
  "evals": [
    {
      "id": 1,
      "prompt": "I have a CSV of monthly sales data in data/sales_2025.csv. Can you find the top 3 months by revenue and make a bar chart?",
      "expected_output": "A bar chart image showing the top 3 months by revenue, with labeled axes and values.",
      "files": ["evals/files/sales_2025.csv"],
      "assertions": [
        "The output includes a bar chart image file",
        "The chart shows exactly 3 months",
        "Both axes are labeled",
        "The chart title or caption mentions revenue"
      ]
    }
  ]
}
```

## Grading outputs

Grading means evaluating each assertion against the actual outputs and recording **PASS** or **FAIL** with specific evidence. The evidence should quote or reference the output, not just state an opinion.

The simplest approach is to give the outputs and assertions to an LLM and ask it to evaluate each one. For assertions that code can check (valid JSON, correct row count, a file that exists with the expected dimensions), use a verification script instead: scripts are more reliable than LLM judgment for mechanical checks, and you can reuse them across iterations. Either way, record the results in `grading.json`:

```json grading.json
{
  "assertion_results": [
    {
      "text": "The output includes a bar chart image file",
      "passed": true,
      "evidence": "Found chart.png (45KB) in outputs directory"
    },
    {
      "text": "The chart shows exactly 3 months",
      "passed": true,
      "evidence": "Chart displays bars for March, July, and November"
    },
    {
      "text": "Both axes are labeled",
      "passed": false,
      "evidence": "Y-axis is labeled 'Revenue ($)' but X-axis has no label"
    },
    {
      "text": "The chart title or caption mentions revenue",
      "passed": true,
      "evidence": "Chart title reads 'Top 3 Months by Revenue'"
    }
  ],
  "summary": {
    "passed": 3,
    "failed": 1,
    "total": 4,
    "pass_rate": 0.75
  }
}
```
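
A verification script can emit this same structure directly. Below is a minimal sketch for the missing-emails test case. The two assertions, the output name `customers_clean.csv`, the `email` column, and the helper names are assumptions for illustration, as is the choice to treat any remaining blank email as a failure.

```python
import csv
import json
import tempfile
from pathlib import Path

OUTPUT_NAME = "customers_clean.csv"  # Assumption: name of the cleaned file.


def file_exists(outputs: Path) -> tuple[bool, str]:
    path = outputs / OUTPUT_NAME
    if path.is_file():
        return True, f"Found {path.name} ({path.stat().st_size} bytes)"
    return False, f"{OUTPUT_NAME} not found in outputs directory"


def no_blank_emails(outputs: Path) -> tuple[bool, str]:
    path = outputs / OUTPUT_NAME
    if not path.is_file():
        return False, f"{OUTPUT_NAME} not found in outputs directory"
    with path.open(newline="", encoding="utf-8") as f:
        rows = list(csv.DictReader(f))
    # Assumption: the column is called "email".
    blank = sum(1 for row in rows if not (row.get("email") or "").strip())
    return blank == 0, f"{blank} of {len(rows)} rows have an empty email"


def grade(outputs: Path, checks: dict) -> dict:
    """Hypothetical helper: run each check and build the grading.json structure."""
    results = []
    for text, check in checks.items():
        ok, evidence = check(outputs)
        results.append({"text": text, "passed": ok, "evidence": evidence})
    passed = sum(r["passed"] for r in results)
    total = len(results)
    summary = {"passed": passed, "failed": total - passed, "total": total,
               "pass_rate": passed / total if total else 0.0}
    return {"assertion_results": results, "summary": summary}


CHECKS = {
    "The output includes a cleaned CSV file": file_exists,
    "No row has an empty email": no_blank_emails,
}

# Demo with made-up data: one row still has a blank email.
with tempfile.TemporaryDirectory() as tmp:
    outputs = Path(tmp)
    (outputs / OUTPUT_NAME).write_text("name,email\nAda,ada@example.com\nBob,\n", encoding="utf-8")
    grading = grade(outputs, CHECKS)

print(json.dumps(grading, indent=2))
```

Each check returns its evidence along with the verdict, so a scripted PASS or FAIL meets the same evidence standard as an LLM-graded one.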

### Grading principles

* **Require concrete evidence for a PASS.** Don't give the benefit of the doubt. If an assertion says "includes a summary" and the output has a section titled "Summary" with one vague sentence, that's a FAIL — the label is there but the substance isn't.
* **Review the assertions themselves, not just the results.** While grading, notice when assertions are too easy (always pass regardless of skill quality), too hard (always fail even when the output is good), or unverifiable (can't be checked from the output alone). Fix these for the next iteration.

> [!TIP]
>
> For comparing two skill versions, try **blind comparison**: present both outputs to an LLM judge without revealing which came from which version. The judge scores holistic qualities — organization, formatting, usability, polish — on its own rubric, free from bias about which version "should" be better. This complements assertion grading: two outputs might both pass all assertions but differ significantly in overall quality.
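
One way to set up a blind comparison is to assign the outputs to neutral labels in random order and keep the mapping away from the judge. In this sketch, `blind_pair`, the prompt wording, and `fake_judge` (a stand-in for a real LLM call) are all hypothetical.

```python
import random


def blind_pair(outputs: dict[str, str], rng: random.Random) -> tuple[str, dict[str, str]]:
    """Hypothetical helper: return the judge prompt and the hidden label-to-version key."""
    versions = list(outputs)
    rng.shuffle(versions)  # Random order, so position doesn't reveal the version.
    key = dict(zip("AB", versions))
    prompt = (
        "Compare the two outputs on organization, formatting, usability, and polish. "
        "Answer with A or B.\n\n"
        f"Output A:\n{outputs[key['A']]}\n\nOutput B:\n{outputs[key['B']]}"
    )
    return prompt, key


def fake_judge(prompt: str) -> str:
    """Stand-in for an LLM call; always answers "A"."""
    return "A"


outputs = {"old_skill": "Chart with no title.", "with_skill": "Chart with a title and labels."}
prompt, key = blind_pair(outputs, random.Random(0))
winner = key[fake_judge(prompt)]  # Unblind only after the verdict is in.
print(winner)
```

Check the outputs themselves for version names or directory paths before sending them, since those would undo the blinding.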

## Aggregating results

Once every run in the iteration is graded, compute summary statistics per configuration and save them to `benchmark.json` alongside the eval directories (e.g., `csv-analyzer-workspace/iteration-1/benchmark.json`):

```json benchmark.json
{
  "run_summary": {
    "with_skill": {
      "pass_rate": { "mean": 0.83, "stddev": 0.06 },
      "time_seconds": { "mean": 45.0, "stddev": 12.0 },
      "tokens": { "mean": 3800, "stddev": 400 }
    },
    "without_skill": {
      "pass_rate": { "mean": 0.33, "stddev": 0.10 },
      "time_seconds": { "mean": 32.0, "stddev": 8.0 },
      "tokens": { "mean": 2100, "stddev": 300 }
    },
    "delta": {
      "pass_rate": 0.50,
      "time_seconds": 13.0,
      "tokens": 1700
    }
  }
}
```

The `delta` is the with-skill mean minus the without-skill mean. It tells you what the skill costs (more time, more tokens) and what it buys (a higher pass rate). A skill that adds 13 seconds but improves the pass rate by 50 percentage points is probably worth it. A skill that doubles token usage for a 2-point improvement might not be.
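
The summary can be computed from the per-run `grading.json` and `timing.json` files. A minimal sketch, assuming one run per eval and configuration, the sample standard deviation, and `None` when there is only one data point; the helper names and demo numbers are made up.

```python
import json
import tempfile
from pathlib import Path
from statistics import fmean, stdev

METRICS = ("pass_rate", "time_seconds", "tokens")


def load_run(run_dir: Path) -> dict:
    """Hypothetical helper: read one run's metrics."""
    grading = json.loads((run_dir / "grading.json").read_text(encoding="utf-8"))
    timing = json.loads((run_dir / "timing.json").read_text(encoding="utf-8"))
    return {"pass_rate": grading["summary"]["pass_rate"],
            "time_seconds": timing["duration_ms"] / 1000,  # timing.json stores milliseconds
            "tokens": timing["total_tokens"]}


def aggregate(iteration: Path) -> dict:
    """Hypothetical helper: build the benchmark.json structure."""
    summary = {}
    for config in ("with_skill", "without_skill"):
        runs = [load_run(d) for d in sorted(iteration.glob(f"eval-*/{config}"))]
        summary[config] = {}
        for metric in METRICS:
            values = [run[metric] for run in runs]
            # Assumption: sample stddev; undefined (None) for a single value.
            summary[config][metric] = {"mean": fmean(values),
                                       "stddev": stdev(values) if len(values) > 1 else None}
    summary["delta"] = {m: summary["with_skill"][m]["mean"] - summary["without_skill"][m]["mean"]
                        for m in METRICS}
    return {"run_summary": summary}


# Made-up runs: (eval, config, pass_rate, duration_ms, total_tokens)
DEMO = [("eval-a", "with_skill", 0.75, 40000, 3600), ("eval-b", "with_skill", 1.0, 50000, 4000),
        ("eval-a", "without_skill", 0.25, 30000, 2000), ("eval-b", "without_skill", 0.5, 34000, 2200)]

with tempfile.TemporaryDirectory() as tmp:
    for name, config, rate, ms, tokens in DEMO:
        run_dir = Path(tmp) / name / config
        run_dir.mkdir(parents=True)
        (run_dir / "grading.json").write_text(json.dumps({"summary": {"pass_rate": rate}}))
        (run_dir / "timing.json").write_text(json.dumps({"total_tokens": tokens, "duration_ms": ms}))
    benchmark = aggregate(Path(tmp))

print(benchmark["run_summary"]["delta"])
# {'pass_rate': 0.5, 'time_seconds': 13.0, 'tokens': 1700.0}
```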

> [!NOTE]
>
> Standard deviation (`stddev`) only measures run-to-run consistency when each eval is run multiple times; with single runs it reflects differences between test cases instead. In early iterations with just 2-3 test cases and single runs, focus on the raw pass counts and the delta. The statistical measures become useful as you expand the test set and run each eval multiple times.
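
A small illustration with made-up pass rates shows how single runs can hide an inconsistent eval that repeated runs expose:

```python
from statistics import stdev

# Made-up pass rates: three repeated runs of each eval.
runs = {
    "eval-top-months-chart": [1.0, 1.0, 1.0],
    "eval-clean-missing-emails": [1.0, 0.5, 0.75],
}

# One run per eval: the spread is taken across different test cases.
single_run = stdev(rates[0] for rates in runs.values())

# Repeated runs: the spread is taken within each test case.
per_eval = {name: stdev(rates) for name, rates in runs.items()}

print(single_run)  # 0.0
print(per_eval)    # {'eval-top-months-chart': 0.0, 'eval-clean-missing-emails': 0.25}
```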

## Analyzing patterns

Aggregate statistics can hide important patterns. After computing the benchmarks:

* **Remove or replace assertions that always pass in both configurations.** These don't tell you anything useful, because the model handles them fine without the skill. They inflate both pass rates and dilute the delta without reflecting actual skill value.
* **Investigate assertions that always fail in both configurations.** The assertion may be broken (asking for something the model can't do), the test case may be too hard, or the assertion may be checking for the wrong thing. Fix these before the next iteration.
* **Study assertions that pass with the skill but fail without.** This is where the skill is clearly adding value. Understand *why* — which instructions or scripts made the difference?
* **Tighten instructions when results are inconsistent across runs.** If the same eval passes on some runs and fails on others (reflected as high `stddev` in the benchmark), the eval may be flaky (sensitive to model randomness), or the skill's instructions may be ambiguous enough that the model interprets them differently each time. Add examples or more specific guidance to reduce ambiguity.
* **Check time and token outliers.** If one eval takes 3x longer than the others, read its execution transcript (the full log of what the model did during the run) to find the bottleneck.
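
Most of this triage is mechanical once you collect the PASS/FAIL results per assertion. The sketch below shows one way to sort them. The helper names and sample data are hypothetical, the "skill hurts" bucket is an addition for completeness, and comparing each eval against the median of the others is an assumed reading of "3x longer than the others".

```python
from statistics import median


def classify(with_skill: list[bool], without_skill: list[bool]) -> str:
    """Hypothetical helper: bucket one assertion from its results across runs."""
    if any(with_skill) and not all(with_skill):
        return "inconsistent"  # tighten instructions
    if all(with_skill):
        return "always passes" if all(without_skill) else "skill helps"
    # Every with-skill run failed. "skill hurts" is an assumed extra bucket.
    return "skill hurts" if any(without_skill) else "always fails"


def outliers(values: dict[str, float], factor: float = 3.0) -> list[str]:
    """Hypothetical helper: evals at least `factor` times the median of the others."""
    flagged = []
    for name, value in values.items():
        others = [v for other, v in values.items() if other != name]
        if others and value >= factor * median(others):
            flagged.append(name)
    return flagged


# Made-up results: assertion -> (with-skill runs, without-skill runs)
results = {
    "includes an image file": ([True, True], [True, True]),
    "both axes labeled": ([True, True], [False, False]),
    "exactly 3 months": ([True, False], [False, False]),
    "title mentions revenue": ([False, False], [False, False]),
}
buckets = {text: classify(*runs) for text, runs in results.items()}
slow = outliers({"eval-a": 30.0, "eval-b": 34.0, "eval-c": 120.0})  # seconds

print(buckets)
print(slow)  # ['eval-c']
```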

## Reviewing results with a human

Assertion grading and pattern analysis catch a lot, but they only check what you thought to write assertions for. A human reviewer brings a fresh perspective — catching issues you didn't anticipate, noticing when the output is technically correct but misses the point, or spotting problems that are hard to express as pass/fail checks. For each test case, review the actual outputs alongside the grades.

Record specific feedback for each test case and save it in the workspace (e.g., as a `feedback.json` alongside the eval directories):

```json feedback.json
{
  "eval-top-months-chart": "The chart is missing axis labels and the months are in alphabetical order instead of chronological.",
  "eval-clean-missing-emails": ""
}
```

"The chart is missing axis labels" is actionable; "looks bad" is not. Empty feedback means the output looked fine — that test case passed your review. During the [iteration step](#iterating-on-the-skill), focus your improvements on the test cases where you had specific complaints.

## Iterating on the skill

After grading and reviewing, you have three sources of signal:

* **Failed assertions** point to specific gaps — a missing step, an unclear instruction, or a case the skill doesn't handle.
* **Human feedback** points to broader quality issues — the approach was wrong, the output was poorly structured, or the skill produced a technically correct but unhelpful result.
* **Execution transcripts** reveal *why* things went wrong. If the agent ignored an instruction, the instruction may be ambiguous. If the agent spent time on unproductive steps, those instructions may need to be simplified or removed.

The most effective way to turn these signals into skill improvements is to give all three — along with the current `SKILL.md` — to an LLM and ask it to propose changes. The LLM can synthesize patterns across failed assertions, reviewer complaints, and transcript behavior that would be tedious to connect manually. When prompting the LLM, include these guidelines:

* **Generalize from feedback.** The skill will be used across many different prompts, not just the test cases. Fixes should address underlying issues broadly rather than adding narrow patches for specific examples.
* **Keep the skill lean.** Fewer, better instructions often outperform exhaustive rules. If transcripts show wasted work (unnecessary validation, unneeded intermediate outputs), remove those instructions. If pass rates plateau despite adding more rules, the skill may be over-constrained — try removing instructions and see if results hold or improve.
* **Explain the why.** Reasoning-based instructions ("Do X because Y tends to cause Z") work better than rigid directives ("ALWAYS do X, NEVER do Y"). Models follow instructions more reliably when they understand the purpose.
* **Bundle repeated work.** If every test run independently wrote a similar helper script (a chart builder, a data parser), that's a signal to bundle the script into the skill's `scripts/` directory. See [Using scripts](/skill-creation/using-scripts) for how to do this.
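
Assembling the three signals, the current `SKILL.md`, and these guidelines into one request could look like the following sketch. The function name, section headings, prompt wording, and sample inputs are assumptions; sending the prompt to a model is left out.

```python
# Condensed versions of the four guidelines.
GUIDELINES = [
    "Generalize from feedback; avoid narrow patches for specific test cases.",
    "Keep the skill lean; remove instructions that cause wasted work.",
    "Explain the reasoning behind each instruction.",
    "Bundle repeated helper code into scripts/.",
]


def improvement_prompt(skill_md: str, gradings: dict, feedback: dict, transcripts: dict) -> str:
    """Hypothetical helper: each dict is keyed by eval directory name."""
    failed = [f"- {name}: {r['text']} ({r['evidence']})"
              for name, grading in gradings.items()
              for r in grading["assertion_results"] if not r["passed"]]
    complaints = [f"- {name}: {note}" for name, note in feedback.items() if note.strip()]
    logs = [f"### {name}\n{log}" for name, log in transcripts.items()]
    # Assumption: plain markdown headings separate the sections.
    sections = [
        "Propose improvements to this skill.",
        "## Guidelines\n" + "\n".join(f"- {g}" for g in GUIDELINES),
        "## Current SKILL.md\n" + skill_md,
        "## Failed assertions\n" + ("\n".join(failed) or "None"),
        "## Human feedback\n" + ("\n".join(complaints) or "None"),
        "## Execution transcripts\n" + ("\n\n".join(logs) or "None"),
    ]
    return "\n\n".join(sections)


# Placeholder inputs for illustration.
request = improvement_prompt(
    skill_md="Make a bar chart from the CSV.",
    gradings={"eval-top-months-chart": {"assertion_results": [
        {"text": "Both axes are labeled", "passed": False, "evidence": "X-axis has no label"},
        {"text": "The chart shows exactly 3 months", "passed": True, "evidence": "3 bars"},
    ]}},
    feedback={"eval-clean-missing-emails": ""},
    transcripts={},
)
print(request)
```

Only failed assertions and non-empty feedback are included, which keeps the request focused on what needs to change.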

### The loop

1. Give the eval signals and current `SKILL.md` to an LLM and ask it to propose improvements.
2. Review and apply the changes.
3. Rerun all test cases in a new `iteration-<N+1>/` directory.
4. Grade and aggregate the new results.
5. Review with a human. Repeat.

Stop when you're satisfied with the results, feedback is consistently empty, or you're no longer seeing meaningful improvement between iterations.
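
Two pieces of the loop's bookkeeping are easy to script: picking the next iteration directory and checking the measurable stopping conditions. In this sketch the helper names, the 2-point `min_gain` threshold, and the two-iteration `window` are assumptions to tune for your own skill.

```python
import tempfile
from pathlib import Path


def next_iteration(workspace: Path) -> Path:
    """Hypothetical helper: path for iteration-<N+1>, comparing N numerically."""
    suffixes = [p.name[len("iteration-"):] for p in workspace.glob("iteration-*")]
    latest = max((int(s) for s in suffixes if s.isdigit()), default=0)
    return workspace / f"iteration-{latest + 1}"


def should_stop(pass_rates: list[float], feedback: list[dict[str, str]],
                min_gain: float = 0.02, window: int = 2) -> bool:
    """Hypothetical helper: both lists hold one entry per iteration, oldest first."""
    # Assumption: min_gain and window define "meaningful" and "consistently".
    gains = [new - old for old, new in zip(pass_rates, pass_rates[1:])]
    plateau = len(gains) >= window and all(g < min_gain for g in gains[-window:])
    quiet = len(feedback) >= window and all(
        not note.strip() for fb in feedback[-window:] for note in fb.values())
    return plateau or quiet


with tempfile.TemporaryDirectory() as tmp:
    for n in (1, 9, 10):
        (Path(tmp) / f"iteration-{n}").mkdir()
    upcoming = next_iteration(Path(tmp)).name

complaint = {"eval-top-months-chart": "months are out of order"}  # made-up feedback
print(upcoming)                                                # iteration-11
print(should_stop([0.6, 0.8], [complaint, complaint]))         # False
print(should_stop([0.6, 0.8, 0.81, 0.81], [complaint] * 4))    # True
```

Treat a `True` result as a prompt to review rather than a verdict: a drop in pass rate also counts as "no gain" here, and whether you're satisfied with the results remains a human call.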

> [!TIP]
>
> The [`skill-creator`](https://github.com/anthropics/skills/tree/main/skills/skill-creator) skill automates much of this workflow: running evals, grading assertions, aggregating benchmarks, and presenting results for human review.