# Optimizing skill descriptions
Source: https://agentskills.io/skill-creation/optimizing-descriptions

How to improve your skill's description so it triggers reliably on relevant prompts.

A skill only helps if it gets activated. The `description` field in your `SKILL.md` frontmatter is the primary mechanism agents use to decide whether to load a skill for a given task. An under-specified description means the skill won't trigger when it should; an over-broad description means it triggers when it shouldn't.

This guide covers how to systematically test and improve your skill's description for triggering accuracy.

## How skill triggering works

Agents use [progressive disclosure](/specification#progressive-disclosure) to manage context. At startup, they load only the `name` and `description` of each available skill — just enough to decide when a skill might be relevant. When a user's task matches a description, the agent reads the full `SKILL.md` into context and follows its instructions.

This means the description carries the entire burden of triggering. If the description doesn't convey when the skill is useful, the agent won't know to reach for it.
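
To make the two stages concrete, here is a minimal sketch of what the agent can see at startup versus after activation. It is an illustration, not how any particular client is implemented: the one-folder-per-skill layout, the function names, and the `csv-analysis` skill are all hypothetical, and the parser assumes single-line frontmatter values.

```bash
#!/bin/bash
# Assumption: skills live at <skills_dir>/<skill>/SKILL.md and their
# frontmatter values fit on one line (no folded or quoted YAML).

# Print the value of one frontmatter field, stopping at the closing "---".
frontmatter_field() {
  awk -v key="$2" '
    /^---$/ { if (++fences == 2) exit; next }
    fences == 1 && index($0, key ": ") == 1 { print substr($0, length(key) + 3); exit }
  ' "$1"
}

# Startup stage (hypothetical helper): only name and description are exposed.
list_skills() {
  local file
  for file in "$1"/*/SKILL.md; do
    printf '%s: %s\n' \
      "$(frontmatter_field "$file" name)" \
      "$(frontmatter_field "$file" description)"
  done
}

# Activation stage (hypothetical helper): the full file is read.
load_skill() {
  cat "$1/$2/SKILL.md"
}

# Demo with a made-up skill.
skills_dir=$(mktemp -d)
mkdir "$skills_dir/csv-analysis"
cat > "$skills_dir/csv-analysis/SKILL.md" <<'EOF'
---
name: csv-analysis
description: Use this skill when the user wants to explore CSV data.
---
Step 1: inspect the header row before computing anything.
EOF

list_skills "$skills_dir"
```

The "Step 1" instruction never appears in the output of `list_skills`, so nothing in the body can help the skill get selected.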

One important nuance: agents typically only consult skills for tasks that require knowledge or capabilities beyond what they can handle alone. A simple, one-step request like "read this PDF" may not trigger a PDF skill even if the description matches perfectly, because the agent can handle it with basic tools. Tasks that involve specialized knowledge — an unfamiliar API, a domain-specific workflow, or an uncommon format — are where a well-written description can make the difference.

## Writing effective descriptions

Before testing, it helps to know what a good description looks like. A few principles:

* **Use imperative phrasing.** Frame the description as an instruction to the agent: "Use this skill when..." rather than "This skill does..." The agent is deciding whether to act, so tell it when to act.
* **Focus on user intent, not implementation.** Describe what the user is trying to achieve, not the skill's internal mechanics. The agent matches against what the user asked for.
* **Err on the side of being pushy.** Explicitly list contexts where the skill applies, including cases where the user doesn't name the domain directly: "even if they don't explicitly mention 'CSV' or 'analysis.'"
* **Keep it concise.** A few sentences to a short paragraph is usually right — long enough to cover the skill's scope, short enough that it doesn't bloat the agent's context across many skills. The [specification](/specification#description-field) enforces a hard limit of 1024 characters.
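
Two of these principles can be checked mechanically before you spend any agent runs. The sketch below uses a hypothetical `lint_description` helper; matching the literal phrase "Use this skill when" is an assumed stand-in for imperative phrasing, and it says nothing about whether the description captures user intent.

```bash
#!/bin/bash
# Hypothetical helper: print each problem found and return 1 if there are any.
lint_description() {
  local desc="$1" rc=0

  # Hard limit from the specification. ${#desc} counts characters
  # under a UTF-8 locale and bytes under the C locale.
  if [ "${#desc}" -gt 1024 ]; then
    echo "too long: ${#desc} characters"
    rc=1
  fi

  # Assumption: this exact phrase is used as a rough proxy for imperative phrasing.
  case "$desc" in
    *"Use this skill when"*) ;;
    *) echo "missing imperative clause"; rc=1 ;;
  esac

  return "$rc"
}

lint_description "Process CSV files." || echo "needs work"
lint_description "Use this skill when the user has a CSV file." && echo "ok"
```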

## Designing trigger eval queries

To test triggering, you need a set of eval queries — realistic user prompts labeled with whether they should or shouldn't trigger your skill.

```json eval_queries.json theme={null}
[
  { "query": "I've got a spreadsheet in ~/data/q4_results.xlsx with revenue in col C and expenses in col D — can you add a profit margin column and highlight anything under 10%?", "should_trigger": true },
  { "query": "whats the quickest way to convert this json file to yaml", "should_trigger": false }
]
```

Aim for about 20 queries: 8-10 that should trigger and 8-10 that shouldn't.
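
A quick count helps confirm the balance before you run anything. This is a minimal sketch, assuming `jq` is installed and the file has the shape shown above; `count_labels` and the sample queries are hypothetical.

```bash
#!/bin/bash
# Hypothetical helper: count each label, plus entries whose
# should_trigger is missing or is not a JSON boolean.
count_labels() {
  jq -r '
    (map(select(.should_trigger == true)) | length) as $pos
    | (map(select(.should_trigger == false)) | length) as $neg
    | "total=\(length) should=\($pos) should_not=\($neg) unlabeled=\(length - $pos - $neg)"
  ' "$1"
}

# Made-up sample: the last entry uses the string "true" by mistake.
sample=$(mktemp)
cat > "$sample" <<'EOF'
[
  { "query": "analyze my sales csv", "should_trigger": true },
  { "query": "convert this json to yaml", "should_trigger": false },
  { "query": "chart this data file", "should_trigger": "true" }
]
EOF

count_labels "$sample"
# total=3 should=1 should_not=1 unlabeled=1
```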

### Should-trigger queries

These test whether the description captures the skill's scope. Vary them along several axes:

* **Phrasing**: some formal, some casual, some with typos or abbreviations.
* **Explicitness**: some name the skill's domain directly ("analyze this CSV"), others describe the need without naming it ("my boss wants a chart from this data file").
* **Detail**: mix terse prompts with context-heavy ones — a short "analyze my sales CSV and make a chart" alongside a longer message with file paths, column names, and backstory.
* **Complexity**: vary the number of steps and decision points. Include single-step tasks alongside multi-step workflows to test whether the agent still recognizes the skill as relevant when the matching task is buried in a longer chain.

The most useful should-trigger queries are ones where the skill would help but the connection isn't obvious from the query alone. These are the cases where description wording makes the difference — if the query already asks for exactly what the skill does, any reasonable description would trigger.

### Should-not-trigger queries

The most valuable negative test cases are **near-misses** — queries that share keywords or concepts with your skill but actually need something different. These test whether the description is precise, not just broad.

For a CSV analysis skill, weak negative examples would be:

* `"Write a fibonacci function"` — obviously irrelevant, tests nothing.
* `"What's the weather today?"` — no keyword overlap, too easy.

Strong negative examples:

* `"I need to update the formulas in my Excel budget spreadsheet"` — shares "spreadsheet" and "data" concepts, but needs Excel editing, not CSV analysis.
* `"can you write a python script that reads a csv and uploads each row to our postgres database"` — involves CSV, but the task is database ETL, not analysis.

### Tips for realism

Real user prompts contain context that generic test queries lack. Include:

* File paths (`~/Downloads/report_final_v2.xlsx`)
* Personal context (`"my manager asked me to..."`)
* Specific details (column names, company names, data values)
* Casual language, abbreviations, and occasional typos

## Testing whether a description triggers

The basic approach: run each query through your agent with the skill installed and observe whether the agent invokes it. Make sure the skill is registered and discoverable by your agent — how this works varies by client (e.g., a skills directory, a configuration file, or a CLI flag).

Most agent clients provide some form of observability — execution logs, tool call histories, or verbose output — that lets you see which skills were consulted during a run. Check your client's documentation for details. The skill triggered if the agent loaded your skill's `SKILL.md`; it didn't trigger if the agent proceeded without consulting it.

A query "passes" if:

* `should_trigger` is `true` and the skill was invoked, or
* `should_trigger` is `false` and the skill was not invoked.

### Running multiple times

Model behavior is nondeterministic — the same query might trigger the skill on one run but not the next. Run each query multiple times (3 is a reasonable starting point) and compute a **trigger rate**: the fraction of runs where the skill was invoked.

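A should-trigger query passes if its trigger rate is above a threshold (0.5 is a reasonable default). A should-not-trigger query passes if its trigger rate is below that threshold. With a 0.5 threshold, an odd number of runs avoids ties; a rate exactly at the threshold passes under neither rule.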
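
The pass rule can be sketched as a small function. Bash has no floating-point arithmetic, so this version assumes the threshold is given as a whole percentage and cross-multiplies instead of dividing; the name `query_passes` is hypothetical.

```bash
#!/bin/bash
# Hypothetical helper. Usage: query_passes <true|false> <triggers> <runs> [threshold_pct]
# Returns 0 if the query passes, 1 otherwise.
query_passes() {
  local should="$1" triggers="$2" runs="$3" pct="${4:-50}"

  # triggers / runs > pct / 100  is equivalent to  triggers * 100 > pct * runs
  local observed=$((triggers * 100))
  local cutoff=$((pct * runs))

  if [ "$should" = true ]; then
    [ "$observed" -gt "$cutoff" ]
  else
    [ "$observed" -lt "$cutoff" ]
  fi
}

query_passes true 2 3 && echo "pass: triggered in 2 of 3 runs, as it should"
query_passes false 2 3 || echo "fail: triggered in 2 of 3 runs, but should not"
```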

With 20 queries at 3 runs each, that's 60 invocations. You'll want to script this. Here's the general structure — replace the `claude` invocation and detection logic in `check_triggered` with whatever your agent client provides:

```bash theme={null}
#!/bin/bash
QUERIES_FILE="${1:?Usage: $0 <queries.json>}"
SKILL_NAME="my-skill"
RUNS=3

# This example uses Claude Code's JSON output to check for Skill tool calls.
# Replace this function with detection logic for your agent client.
# Should return 0 (success) if the skill was invoked, 1 otherwise.
check_triggered() {
  local query="$1"
  claude -p "$query" --output-format json 2>/dev/null \
    | jq -e --arg skill "$SKILL_NAME" \
      'any(.messages[].content[]; .type == "tool_use" and .name == "Skill" and .input.skill == $skill)' \
      > /dev/null 2>&1
}

count=$(jq length "$QUERIES_FILE")
for i in $(seq 0 $((count - 1))); do
  query=$(jq -r ".[$i].query" "$QUERIES_FILE")
  should_trigger=$(jq -r ".[$i].should_trigger" "$QUERIES_FILE")
  triggers=0

  for run in $(seq 1 $RUNS); do
    check_triggered "$query" && triggers=$((triggers + 1))
  done

  jq -n \
    --arg query "$query" \
    --argjson should_trigger "$should_trigger" \
    --argjson triggers "$triggers" \
    --argjson runs "$RUNS" \
    '{query: $query, should_trigger: $should_trigger, triggers: $triggers, runs: $runs, trigger_rate: ($triggers / $runs)}'
done | jq -s '.'
```

> [!TIP]
>
> If your agent client supports it, you can stop a run early once the outcome is clear — the agent either consulted the skill or started working without it. This can significantly reduce the time and cost of running the full eval set.
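
One way to stop early is to read the agent's events as they arrive and kill the process at the first decisive one. The sketch below assumes a made-up event format (`skill:<name>` and `tool:<name>`, one per line) and treats the first non-skill tool call as "started working without it"; `run_until_decided` and both stand-in agents are hypothetical.

```bash
#!/bin/bash
# Hypothetical helper. Usage: run_until_decided <skill> <command> [args...]
# Returns 0 if the skill was loaded before any other tool call, 1 otherwise.
run_until_decided() {
  local skill="$1" dir pid line rc=1
  shift
  dir=$(mktemp -d)
  mkfifo "$dir/events"

  # Run the agent in the background, streaming its events into the pipe.
  "$@" > "$dir/events" &
  pid=$!

  # Assumption: one event per line, "skill:<name>" or "tool:<name>".
  while IFS= read -r line; do
    case "$line" in
      "skill:$skill") rc=0; break ;;
      tool:*) break ;;
    esac
  done < "$dir/events"

  # The outcome is known (or the agent finished), so stop and reap it.
  kill "$pid" 2>/dev/null || true
  wait "$pid" 2>/dev/null || true
  rm -r "$dir"
  return "$rc"
}

# Stand-in agents: emit one event, then simulate 30 seconds of further work.
agent_with_skill() { echo "skill:my-skill"; exec sleep 30; }
agent_without_skill() { echo "tool:read_file"; exec sleep 30; }

run_until_decided my-skill agent_with_skill && echo "triggered"
run_until_decided my-skill agent_without_skill || echo "not triggered"
```

If your agent often inspects files before it loads a skill, the first-tool-call cutoff will undercount triggers, so loosen it to match what you see in full runs.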

## Avoiding overfitting with train/validation splits

If you optimize the description against all your queries, you risk overfitting — crafting a description that works for these specific phrasings but fails on new ones.

The solution is to split your query set:

* **Train set (\~60%)**: the queries you use to identify failures and guide improvements.
* **Validation set (\~40%)**: queries you set aside and only use to check whether improvements generalize.

Make sure both sets contain a proportional mix of should-trigger and should-not-trigger queries; don't accidentally put all the positives in one set. Shuffle randomly within each label, then keep the split fixed across iterations so pass rates stay comparable from one description to the next.

If you're using a script like the one [above](#running-multiple-times), you can split your queries into two files — `train_queries.json` and `validation_queries.json` — and run the script against each one separately.
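
A minimal sketch of that split, assuming `jq` and `awk` are available: it shuffles each label separately and sends about 60% of each to the train file. The `split_queries` name, the default seed, and the generated queries are hypothetical.

```bash
#!/bin/bash
# Hypothetical helper. Usage: split_queries <input.json> <output_dir> [seed]
split_queries() {
  local input="$1" outdir="$2" seed="${3:-42}" tmp want n k
  tmp=$(mktemp -d)
  : > "$tmp/train"
  : > "$tmp/validation"

  for want in true false; do
    # One query per line, prefixed with a seeded random key, sorted, key removed.
    jq -c --argjson want "$want" '.[] | select(.should_trigger == $want)' "$input" \
      | awk -v seed="$seed" 'BEGIN { srand(seed) }
          { printf "%d\t%s\n", int(rand() * 1000000000), $0 }' \
      | sort -n | cut -f2- > "$tmp/group"

    n=$(wc -l < "$tmp/group")
    k=$(( (n * 60 + 50) / 100 ))  # 60% of this label, rounded to nearest
    awk -v k="$k" 'NR <= k' "$tmp/group" >> "$tmp/train"
    awk -v k="$k" 'NR > k' "$tmp/group" >> "$tmp/validation"
  done

  # Collect the lines back into JSON arrays.
  jq -s '.' "$tmp/train" > "$outdir/train_queries.json"
  jq -s '.' "$tmp/validation" > "$outdir/validation_queries.json"
  rm -r "$tmp"
}

# Demo: 20 placeholder queries, 10 of each label.
work=$(mktemp -d)
jq -n '[range(20) | {query: "query \(.)", should_trigger: (. % 2 == 0)}]' > "$work/all.json"
split_queries "$work/all.json" "$work"
jq length "$work/train_queries.json"       # 12
jq length "$work/validation_queries.json"  # 8
```

The same seed can give a different order under a different `awk` implementation, so generate the two files once and reuse them rather than re-splitting each iteration.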

## The optimization loop

1. **Evaluate** the current description on both *train and validation sets*. The train results guide your changes; the validation results tell you whether those changes are generalizing.
2. **Identify failures** in the *train set*: which should-trigger queries didn't trigger? Which should-not-trigger queries did?
   * Only use train set failures to guide your changes — whether you're revising the description yourself or prompting an LLM, keep validation set results out of the process.
3. **Revise the description.** Focus on generalizing:
   * If should-trigger queries are failing, the description may be too narrow. Broaden the scope or add context about when the skill is useful.
   * If should-not-trigger queries are false-triggering, the description may be too broad. Add specificity about what the skill does *not* do, or clarify the boundary between this skill and adjacent capabilities.
   * Avoid adding specific keywords from failed queries — that's overfitting. Instead, find the general category or concept those queries represent and address that.
   * If you're stuck after several iterations, try a structurally different approach to the description rather than incremental tweaks. A different framing or sentence structure may break through where refinement can't.
   * Check that the description stays within the 1024-character limit, since descriptions tend to grow during optimization.
4. **Repeat** steps 1-3 until all *train set* queries pass or you stop seeing meaningful improvement.
5. **Select the best iteration** by its validation pass rate — the fraction of queries in the *validation set* that passed. Note that the best description may not be the last one you produced; an earlier iteration might have a higher validation pass rate than later ones that overfit to the train set.
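
Steps 2 and 5 can be sketched on top of the eval script's JSON output. This assumes you save each iteration's results as `iter-N/train.json` and `iter-N/validation.json` and use the 0.5 threshold; the directory layout, the function names, and the demo numbers are all hypothetical.

```bash
#!/bin/bash
# Shared jq definition of the pass rule (assumed threshold: 0.5).
PASS='def pass: if .should_trigger then .trigger_rate > 0.5 else .trigger_rate < 0.5 end;'

# Step 2: print failing queries. Call this on train results only.
list_failures() {
  jq -r "$PASS"' .[] | select(pass | not) | .query' "$1"
}

# Fraction of queries in a results file that passed.
pass_rate() {
  jq "$PASS"' (map(select(pass)) | length) / length' "$1"
}

# Step 5: print the iteration with the highest validation pass rate.
# The stable sort keeps the first-listed iteration on ties.
best_iteration() {
  local file
  for file in "$1"/iter-*/validation.json; do
    printf '%s %s\n' "$(pass_rate "$file")" "$(basename "$(dirname "$file")")"
  done | LC_ALL=C sort -s -k1,1nr | head -n 1 | cut -d' ' -f2
}

# Demo with made-up rates for one positive query (a) and one negative query (b).
results=$(mktemp -d)
write_result() {
  mkdir -p "$results/$1"
  printf '[{"query":"a","should_trigger":true,"trigger_rate":%s},
           {"query":"b","should_trigger":false,"trigger_rate":%s}]\n' "$3" "$4" \
    > "$results/$1/$2.json"
}
write_result iter-1 train 0.33 0
write_result iter-1 validation 0.33 0
write_result iter-2 validation 1 0.33
write_result iter-3 validation 1 0.67

list_failures "$results/iter-1/train.json"  # a
best_iteration "$results"                   # iter-2
```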

Five iterations are usually enough. If pass rates aren't improving, the problem may be the queries (too easy, too hard, or poorly labeled) rather than the description.

> [!TIP]
>
> The [`skill-creator`](https://github.com/anthropics/skills/tree/main/skills/skill-creator) skill automates this loop end to end: it splits the eval set, evaluates trigger rates in parallel, proposes description improvements using Claude, and generates a live HTML report you can watch as it runs.

## Applying the result

Once you've selected the best description:

1. Update the `description` field in your `SKILL.md` frontmatter.
2. Verify the description is within the [1024-character limit](/specification#description-field).
3. Verify the description triggers as expected. Try a few prompts manually as a quick sanity check. For a more rigorous test, write 5-10 fresh queries (a mix of should-trigger and should-not-trigger) and run them through the eval script — since these queries were never part of the optimization process, they give you an honest check on whether the description generalizes.
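
For step 2, a multi-line description has to be unfolded before you count it. The sketch below is not a YAML parser: it assumes the value is either an unquoted single line or a one-paragraph folded block (`>` or `>-`), and `read_description` is a hypothetical name.

```bash
#!/bin/bash
# Hypothetical helper: print the frontmatter description as one line.
# Assumption: plain single-line value, or a folded block with no blank lines.
read_description() {
  awk '
    /^---$/ { if (++fences == 2) exit; next }
    fences != 1 { next }
    /^description:/ {
      sub(/^description:[ ]*/, "")
      if ($0 ~ /^>-?$/) folded = 1; else text = $0
      next
    }
    # Indented lines continue the folded block and are joined with spaces.
    folded && /^ / { sub(/^ +/, ""); text = (text == "" ? $0 : text " " $0); next }
    { folded = 0 }
    END { print text }
  ' "$1"
}

# Demo with a made-up SKILL.md.
skill_file=$(mktemp)
cat > "$skill_file" <<'EOF'
---
name: csv-analysis
description: >
  Analyze CSV files.
  Use this skill when the user has tabular data.
---
EOF

desc=$(read_description "$skill_file")
echo "${#desc}/1024 characters"  # 65/1024 characters
```

A YAML parser keeps one trailing newline for `>` (but not for `>-`), so its count can be one higher; leave a little headroom if you are close to the limit.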

Before and after:

```yaml theme={null}
# Before
description: Process CSV files.

# After
description: >
  Analyze CSV and tabular data files — compute summary statistics,
  add derived columns, generate charts, and clean messy data. Use this
  skill when the user has a CSV, TSV, or Excel file and wants to
  explore, transform, or visualize the data, even if they don't
  explicitly mention "CSV" or "analysis."
```

The improved description is more specific about what the skill does (summary stats, derived columns, charts, cleaning) and broader about when it applies (CSV, TSV, Excel; even without explicit keywords).

## Next steps

Once your skill triggers reliably, you'll want to evaluate whether it produces good outputs. See [Evaluating skill output quality](/skill-creation/evaluating-skills) for how to set up test cases, grade results, and iterate.