# Quickstart
Source: https://agentskills.io/skill-creation/quickstart

Create your first Agent Skill and see it work in VS Code.

In this tutorial, you'll create a skill that lets an agent roll dice using a random number generator.

## Prerequisites

* [VS Code](https://code.visualstudio.com/) with [GitHub Copilot](https://marketplace.visualstudio.com/items?itemName=GitHub.copilot)

> [!NOTE]
>
> This tutorial uses VS Code, but Agent Skills are an open format. The same skill works in any compatible agent, including Claude Code and OpenAI Codex.

## Create the skill

A skill is a folder containing a `SKILL.md` file. VS Code looks for skills in `.agents/skills/` by default. Create `.agents/skills/roll-dice/SKILL.md` in your project:

````markdown .agents/skills/roll-dice/SKILL.md
---
name: roll-dice
description: Roll dice using a random number generator. Use when asked to roll a die (d6, d20, etc.), roll dice, or generate a random dice roll.
---

To roll a die, use the following command that generates a random number from 1
to the given number of sides:

```bash
echo $((RANDOM % <sides> + 1))
```

```powershell
Get-Random -Minimum 1 -Maximum (<sides> + 1)
```

Replace `<sides>` with the number of sides on the die (e.g., 6 for a standard
die, 20 for a d20).
````

That's it: one file, under 20 lines. Here's what each part does:

* **`name`**: A short identifier for the skill. It must match the folder name.
* **`description`**: Tells the agent what the skill does and when to use it. The agent relies on this text to decide whether to activate the skill.
* **The body**: Instructions the agent follows once the skill activates. Here, they tell the agent to generate a random number with a terminal command, substituting the number of sides from the user's request.
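
If you want to check the `name` rule from the terminal, here is a minimal sketch. The `check_skill_name` helper is hypothetical (it isn't part of any skills tooling), and it assumes `name` is an unquoted, single-line value in the frontmatter.

```bash
#!/usr/bin/env bash

# Hypothetical helper: compare the frontmatter `name` with the folder name.
# Assumption: `name` is an unquoted value on a single line.
check_skill_name() {
  dir=$1
  # Search from line 2 to the closing `---` and print the value after `name:`.
  name=$(sed -n '2,/^---$/ s/^name:[[:space:]]*//p' "$dir/SKILL.md")
  folder=$(basename "$dir")
  if [ "$name" = "$folder" ]; then
    echo "ok: $name"
  else
    echo "mismatch: name=$name folder=$folder"
    return 1
  fi
}

# Demo in a throwaway directory that is removed on exit.
project=$(mktemp -d)
trap 'rm -rf "$project"' EXIT
mkdir -p "$project/.agents/skills/roll-dice"
printf '%s\n' '---' 'name: roll-dice' 'description: Roll dice.' '---' \
  > "$project/.agents/skills/roll-dice/SKILL.md"

check_skill_name "$project/.agents/skills/roll-dice"  # prints "ok: roll-dice"
```

In your own project, call `check_skill_name .agents/skills/roll-dice` from the project root.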

## Try it out

1. Open your project in VS Code.
2. Open the Copilot Chat panel.
3. Select **Agent** mode from the mode dropdown at the bottom of the chat panel.
4. Type `/skills` to confirm that `roll-dice` appears in the list. If it doesn't, check that the file is at `.agents/skills/roll-dice/SKILL.md` relative to your project root.
5. Ask: **"Roll a d20"**
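
If `roll-dice` is missing in step 4, a quick location check can help. This is a rough sketch with a hypothetical `locate_skill` helper; it only tests the default `.agents/skills/` path and doesn't reproduce how VS Code itself discovers skills.

```bash
#!/usr/bin/env bash

# Hypothetical helper: check the default path, then list any stray skill files.
# Assumption: only the default `.agents/skills/` directory is relevant.
locate_skill() {
  expected="$1/.agents/skills/$2/SKILL.md"
  if [ -f "$expected" ]; then
    echo "found: $expected"
  else
    echo "missing: $expected"
    # Case-insensitive search also catches files named `skill.md`.
    find "$1" -iname 'skill.md'
    return 1
  fi
}

# Demo: the file was saved without the `.agents/` parent folder.
project=$(mktemp -d)
trap 'rm -rf "$project"' EXIT
mkdir -p "$project/skills/roll-dice"
touch "$project/skills/roll-dice/SKILL.md"

locate_skill "$project" roll-dice || echo "move the file to the expected path"
```

From your project root, the equivalent call is `locate_skill . roll-dice`.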

When you send the request in step 5, the agent should activate the `roll-dice` skill. If it asks for permission to run a terminal command, allow it. The agent then runs the command and returns a random number between 1 and 20.
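
To see why the result lands in that range, you can run the skill's Bash command yourself with `<sides>` set to 20. This sketch assumes Bash; the sample size of 1000 rolls and the variable names are illustrative choices.

```bash
#!/usr/bin/env bash
sides=20

# RANDOM % sides yields 0 to sides-1; adding 1 shifts it to 1 to sides.
echo $((RANDOM % sides + 1))

# Roll repeatedly (1000 is an arbitrary sample size) and track the extremes.
min=$sides
max=1
i=0
while [ "$i" -lt 1000 ]; do
  roll=$((RANDOM % sides + 1))
  if [ "$roll" -lt "$min" ]; then min=$roll; fi
  if [ "$roll" -gt "$max" ]; then max=$roll; fi
  i=$((i + 1))
done
echo "observed range: $min to $max"
```

Bash's `RANDOM` returns an integer from 0 to 32767. Because 32768 isn't a multiple of 20, faces 1 through 8 come up very slightly more often, which is negligible for casual dice rolls. The PowerShell version adds 1 for a different reason: `Get-Random` excludes the `-Maximum` value.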

> [!NOTE]
>
> Tool-use reliability varies across models. Some follow skill instructions and run commands consistently, while others may attempt to answer on their own. If the agent responds without running a terminal command, try selecting a different model from the model dropdown.

## How it works

Here's what happened behind the scenes:

1. **Discovery**: When the chat session started, the agent scanned the default skill directories and found your skill. It read only the `name` and `description`, just enough to know when the skill might be relevant.

2. **Activation**: When you asked it to roll a d20, the agent matched your request to the skill's description and loaded the full `SKILL.md` body into context.

3. **Execution**: The agent followed the instructions in the body, replacing `<sides>` in the terminal command with the number of sides in your request.

This process uses **progressive disclosure** to let the agent access many skills without loading all their instructions up front.
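
The three stages can be mimicked in a toy script. This is a sketch, not how any agent is implemented: a fixed keyword match stands in for the model's judgment, the body is reduced to a single command, and the `field` and `body` helpers are hypothetical.

```bash
#!/usr/bin/env bash

# Build a throwaway skills directory. Assumption: the body is one command.
skills_dir=$(mktemp -d)
trap 'rm -rf "$skills_dir"' EXIT
mkdir -p "$skills_dir/roll-dice"
cat > "$skills_dir/roll-dice/SKILL.md" <<'EOF'
---
name: roll-dice
description: Roll dice using a random number generator.
---
echo $((RANDOM % <sides> + 1))
EOF

# Hypothetical helpers: read one frontmatter field, or everything after it.
field() { sed -n "2,/^---\$/ s/^$1:[[:space:]]*//p" "$2"; }
body() { sed '1,/^---$/d' "$1"; }

request="Roll a d20"
keyword="roll"  # Assumption: keyword matching replaces the model's judgment.
selected=""

# 1. Discovery: look only at name and description.
for file in "$skills_dir"/*/SKILL.md; do
  echo "discovered: $(field name "$file")"
  if field description "$file" | grep -qi "$keyword"; then
    selected=$file
  fi
done

if [ -n "$selected" ]; then
  # 2. Activation: load the body of the matching skill only.
  instructions=$(body "$selected")

  # 3. Execution: take the text after the last "d" as the side count and run.
  sides=${request##*d}
  cmd=$(printf '%s\n' "$instructions" | sed "s/<sides>/$sides/")
  result=$(bash -c "$cmd")
  echo "rolled: $result"
fi
```

The discovery loop uses only two short fields per skill, so adding more skills costs little until one of them is actually selected.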

## Next steps

You've created a working Agent Skill. From here:

* **[Best practices](/skill-creation/best-practices)**: How to write skills that are well-scoped and effective.
* **[Optimizing skill descriptions](/skill-creation/optimizing-descriptions)**: Test and improve your skill's description so it activates on the right prompts.
* **[Specification](/specification)**: The complete format reference for `SKILL.md` files.
* **[Example skills](https://github.com/anthropics/skills)**: Browse real-world skills on GitHub.