# Using scripts in skills
Source: https://agentskills.io/skill-creation/using-scripts

How to run commands and bundle executable scripts in your skills.

Skills can instruct agents to run shell commands and bundle reusable scripts in a `scripts/` directory. This guide covers one-off commands, self-contained scripts with their own dependencies, and how to design script interfaces for agentic use.

## One-off commands

When an existing package already does what you need, you can reference it directly in your `SKILL.md` instructions without a `scripts/` directory. Many ecosystems provide tools that auto-resolve dependencies at runtime.

> [tab] uvx
>
> [uvx](https://docs.astral.sh/uv/guides/tools/) runs Python packages in isolated environments with aggressive caching. It ships with [uv](https://docs.astral.sh/uv/).
>
> ```bash
> uvx ruff@0.8.0 check .
> uvx black@24.10.0 .
> ```
>
> * Not bundled with Python; install uv separately.
> * Repeat runs reuse the cache and are near-instant.

> [tab] pipx
>
> [pipx](https://pipx.pypa.io/) runs Python packages in isolated environments. Available via OS package managers (`apt install pipx`, `brew install pipx`).
>
> ```bash
> pipx run 'black==24.10.0' .
> pipx run 'ruff==0.8.0' check .
> ```
>
> * Not bundled with Python — requires a separate install.
> * A mature alternative to `uvx`. While `uvx` has become the standard recommendation, `pipx` remains a reliable option with broader OS package manager availability.

> [tab] npx
>
> [npx](https://docs.npmjs.com/cli/commands/npx) runs npm packages, downloading them on demand. It ships with npm (which ships with Node.js).
>
> ```bash
> npx eslint@9 --fix .
> npx create-vite@6 my-app
> ```
>
> * Bundled with Node.js — no extra install needed.
> * Downloads the package, runs it, and caches it for future use.
> * Pin versions with `npx package@version` for reproducibility.

> [tab] bunx
>
> [bunx](https://bun.sh/docs/cli/bunx) is Bun's equivalent of `npx`. It ships with [Bun](https://bun.sh/).
>
> ```bash
> bunx eslint@9 --fix .
> bunx create-vite@6 my-app
> ```
>
> * Drop-in replacement for `npx` in Bun-based environments.
> * Only appropriate when the user's environment has Bun rather than Node.js.

> [tab] deno run
>
> [deno run](https://docs.deno.com/runtime/reference/cli/run/) runs scripts directly from URLs or specifiers. It ships with [Deno](https://deno.com/).
>
> ```bash theme={null}
> deno run npm:create-vite@6 my-app
> deno run --allow-read npm:eslint@9 -- --fix .
> ```
>
> * Permission flags (`--allow-read`, etc.) are required for filesystem/network access.
> * Use `--` to separate Deno flags from the tool's own flags.

> [tab] go run
>
> [go run](https://pkg.go.dev/cmd/go#hdr-Compile_and_run_Go_program) compiles and runs Go packages directly. It is built into the `go` command.
>
> ```bash
> go run golang.org/x/tools/cmd/goimports@v0.28.0 .
> go run github.com/golangci/golangci-lint/cmd/golangci-lint@v1.62.0 run
> ```
>
> * Built into Go — no extra tooling needed.
> * Pin versions or use `@latest` to make the command explicit.

**Tips for one-off commands in skills:**

* **Pin versions** (e.g., `npx eslint@9.0.0`) so the command behaves the same over time. A major-only pin like `eslint@9` can still pick up new minor and patch releases.
* **State prerequisites** in your `SKILL.md` (e.g., "Requires Node.js 18+") rather than assuming the agent's environment has them. For runtime-level requirements, use the [`compatibility` frontmatter field](/specification#compatibility-field).
* **Move complex commands into scripts.** A one-off command works well when you're invoking a tool with a few flags. When a command grows complex enough that it's hard to get right on the first try, a tested script in `scripts/` is more reliable.
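
All three tips can live in one small wrapper. This is a minimal sketch, assuming a hypothetical `scripts/lint.py` around the `uvx ruff@0.8.0 check` command; the function names and the exit code `127` are illustrative choices.

```python
import shutil
import subprocess
import sys

RUFF_VERSION = "0.8.0"  # pinned so results don't drift over time


def build_command(target: str) -> list[str]:
    """Hypothetical helper: return the pinned command as an argument list."""
    return ["uvx", f"ruff@{RUFF_VERSION}", "check", target]


def run_lint(target: str) -> int:
    """Hypothetical helper: check the prerequisite, then run the tool."""
    cmd = build_command(target)
    if shutil.which(cmd[0]) is None:
        print(
            "Error: uvx not found on PATH. Install uv: https://docs.astral.sh/uv/",
            file=sys.stderr,
        )
        return 127  # assumption: mirror the shell's "command not found" code
    # An argument list avoids shell quoting problems with paths containing spaces.
    return subprocess.run(cmd).returncode
```

A real script would end with `sys.exit(run_lint(sys.argv[1]))`, so the agent only has to run `python3 scripts/lint.py .`.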

## Referencing scripts from `SKILL.md`

Use **relative paths from the skill directory root** to reference bundled files. The agent resolves these paths automatically — no absolute paths needed.

List available scripts in your `SKILL.md` so the agent knows they exist:

```markdown SKILL.md
## Available scripts

- **`scripts/validate.sh`** — Validates configuration files
- **`scripts/process.py`** — Processes input data
```

Then instruct the agent to run them:

````markdown SKILL.md
## Workflow

1. Run the validation script:
   ```bash
   bash scripts/validate.sh "$INPUT_FILE"
   ```

2. Process the results:
   ```bash
   python3 scripts/process.py --input results.json
   ```
````

> [!NOTE]
>
> The same relative-path convention works in support files like `references/*.md` — script execution paths (in code blocks) are relative to the **skill directory root**, because the agent runs commands from there.
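
Because every script path resolves against the skill root, you can check them all the same way. The sketch below is one possible check, not part of any official tooling; `missing_scripts` and its regex are assumptions made for illustration.

```python
import re
from pathlib import Path

# Assumption: script paths contain only word characters, dots, slashes, and dashes.
SCRIPT_REF = re.compile(r"scripts/[\w./-]*\w")


def missing_scripts(skill_root: Path) -> list[str]:
    """Hypothetical helper: list referenced scripts that don't exist on disk."""
    docs = [skill_root / "SKILL.md", *sorted(skill_root.glob("references/*.md"))]
    refs: set[str] = set()
    for doc in docs:
        refs.update(SCRIPT_REF.findall(doc.read_text(encoding="utf-8")))
    # Resolve against the skill root, never against the file that mentions the path.
    return sorted(ref for ref in refs if not (skill_root / ref).exists())
```

A path mentioned in `references/*.md` is joined to `skill_root`, not to `references/`, which matches where the agent runs the command.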

## Self-contained scripts

When you need reusable logic, bundle a script in `scripts/` that declares its own dependencies inline. The agent can run the script with a single command — no separate manifest file or install step required.

Several languages support inline dependency declarations:

> [tab] Python
>
> [PEP 723](https://peps.python.org/pep-0723/) defines a standard format for inline script metadata. Declare dependencies in a commented TOML block that opens with `# /// script` and closes with `# ///`:
>
> ```python scripts/extract.py
> # /// script
> # dependencies = [
> #   "beautifulsoup4",
> # ]
> # ///
>
> from bs4 import BeautifulSoup
>
> html = '<html><body><h1>Welcome</h1><p class="info">This is a test.</p></body></html>'
> print(BeautifulSoup(html, "html.parser").select_one("p.info").get_text())
> ```
>
> Run with [uv](https://docs.astral.sh/uv/) (recommended):
>
> ```bash
> uv run scripts/extract.py
> ```
>
> `uv run` creates an isolated environment, installs the declared dependencies, and runs the script. [pipx](https://pipx.pypa.io/) (`pipx run scripts/extract.py`) also supports PEP 723.
>
> * Pin versions with [PEP 508](https://peps.python.org/pep-0508/) specifiers: `"beautifulsoup4>=4.12,<5"`.
> * Use `requires-python` to constrain the Python version.
> * Use `uv lock --script scripts/extract.py` to create a lockfile for full reproducibility.

> [tab] Deno
>
> Deno's `npm:` and `jsr:` import specifiers name each dependency in the import itself, so the script needs no separate manifest:
>
> ```typescript scripts/extract.ts
> #!/usr/bin/env -S deno run
>
> import * as cheerio from "npm:cheerio@1.0.0";
>
> const html = `<html><body><h1>Welcome</h1><p class="info">This is a test.</p></body></html>`;
> const $ = cheerio.load(html);
> console.log($("p.info").text());
> ```
>
> ```bash
> deno run scripts/extract.ts
> ```
>
> * Use `npm:` for npm packages, `jsr:` for Deno-native packages.
> * Version specifiers follow semver: `@1.0.0` (exact), `@^1.0.0` (compatible).
> * Dependencies are cached globally. Use `--reload` to force re-fetch.
> * Packages with native addons (node-gyp) may not work — packages that ship pre-built binaries work best.

> [tab] Bun
>
> Bun auto-installs missing packages at runtime when no `node_modules` directory is found. Pin versions directly in the import path:
>
> ```typescript scripts/extract.ts
> #!/usr/bin/env bun
>
> import * as cheerio from "cheerio@1.0.0";
>
> const html = `<html><body><h1>Welcome</h1><p class="info">This is a test.</p></body></html>`;
> const $ = cheerio.load(html);
> console.log($("p.info").text());
> ```
>
> ```bash
> bun run scripts/extract.ts
> ```
>
> * No `package.json` or `node_modules` needed. TypeScript works natively.
> * Packages are cached globally. First run downloads; subsequent runs are near-instant.
> * If a `node_modules` directory exists anywhere up the directory tree, auto-install is disabled and Bun falls back to standard Node.js resolution.

> [tab] Ruby
>
> Bundler has shipped with Ruby since 2.6. Use `bundler/inline` to declare gems directly in the script:
>
> ```ruby scripts/extract.rb
> require 'bundler/inline'
>
> gemfile do
>   source 'https://rubygems.org'
>   gem 'nokogiri'
> end
>
> html = '<html><body><h1>Welcome</h1><p class="info">This is a test.</p></body></html>'
> doc = Nokogiri::HTML(html)
> puts doc.at_css('p.info').text
> ```
>
> ```bash
> ruby scripts/extract.rb
> ```
>
> * Pin versions explicitly (`gem 'nokogiri', '~> 1.16'`) — there is no lockfile.
> * A `Gemfile` in the working directory or a `BUNDLE_GEMFILE` environment variable can interfere.
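
To make the Python case concrete, here is a rough sketch of how a runner can find a PEP 723 block and turn it back into TOML. It is modeled on the format PEP 723 describes, not on the internals of `uv` or `pipx`; `read_metadata` is a hypothetical name and the `>=3.11` constraint is only an example.

```python
import re

# Matches the commented lines between "# /// script" and the closing "# ///".
BLOCK = re.compile(r"(?m)^# /// script$\s(?P<content>(?:^#(?:| .*)$\s)+)^# ///$")


def read_metadata(source: str) -> str:
    """Hypothetical helper: return the embedded TOML, or "" if there is none."""
    match = BLOCK.search(source)
    if match is None:
        return ""
    lines = match.group("content").splitlines()
    # Drop the leading "# " (or a bare "#") to recover plain TOML.
    return "\n".join(line[2:] if line.startswith("# ") else line[1:] for line in lines)


SCRIPT = """\
# /// script
# requires-python = ">=3.11"
# dependencies = [
#   "beautifulsoup4>=4.12,<5",
# ]
# ///

from bs4 import BeautifulSoup
"""

print(read_metadata(SCRIPT))
```

On Python 3.11+, the returned text can be passed to `tomllib.loads`. Because the block is made of ordinary comments, plain `python` ignores it and will not install anything.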

## Designing scripts for agentic use

When an agent runs your script, it reads stdout and stderr to decide what to do next. A few design choices make that output easier to act on and reduce wasted attempts.

### Avoid interactive prompts

Running without prompts is a hard requirement of the agent execution environment. Agents operate in non-interactive shells, so they cannot respond to TTY prompts, password dialogs, or confirmation menus. A script that blocks on interactive input will hang indefinitely.

Accept all input via command-line flags, environment variables, or stdin:

```
# Bad: hangs waiting for input
$ python scripts/deploy.py
Target environment: _

# Good: clear error with guidance
$ python scripts/deploy.py
Error: --env is required. Options: development, staging, production.
Usage: python scripts/deploy.py --env staging --tag v1.2.3
```
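
A minimal sketch of the "good" behavior, using `argparse`. The `DEPLOY_ENV` variable, the `latest` default for `--tag`, and the exit code `2` are assumptions for illustration.

```python
import argparse
import os
import sys

ENVS = ("development", "staging", "production")


def main(argv: list[str]) -> int:
    parser = argparse.ArgumentParser(prog="scripts/deploy.py")
    # Assumption: fall back to a hypothetical DEPLOY_ENV variable instead of prompting.
    parser.add_argument("--env", default=os.environ.get("DEPLOY_ENV"))
    parser.add_argument("--tag", default="latest")  # assumption: illustrative default
    args = parser.parse_args(argv)

    if args.env not in ENVS:
        # Fail fast with guidance rather than calling input().
        problem = "is required" if args.env is None else f'cannot be "{args.env}"'
        print(f"Error: --env {problem}. Options: {', '.join(ENVS)}.", file=sys.stderr)
        print("Usage: python scripts/deploy.py --env staging --tag v1.2.3", file=sys.stderr)
        return 2

    print(f"Deploying {args.tag} to {args.env}")
    return 0
```

Wire it up with `sys.exit(main(sys.argv[1:]))`. Validating after parsing covers values from both the flag and the environment variable.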

### Document usage with `--help`

`--help` output is the primary way an agent learns your script's interface. Include a brief description, available flags, and usage examples:

```
Usage: scripts/process.py [OPTIONS] INPUT_FILE

Process input data and produce a summary report.

Options:
  --format FORMAT    Output format: json, csv, table (default: json)
  --output FILE      Write output to FILE instead of stdout
  --verbose          Print progress to stderr

Examples:
  scripts/process.py data.csv
  scripts/process.py --format csv --output report.csv data.csv
```

Keep it concise: the output takes up space in the agent's context window alongside everything else the agent is working with.
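
In Python, `argparse` can generate similar help text from the flag definitions, so the two stay in sync. This sketch reuses the flags from the sample output; `build_parser` is a hypothetical name, and the exact layout will differ slightly from the sample.

```python
import argparse

EXAMPLES = """\
Examples:
  scripts/process.py data.csv
  scripts/process.py --format csv --output report.csv data.csv
"""


def build_parser() -> argparse.ArgumentParser:
    """Hypothetical helper: define the flags and the --help text in one place."""
    parser = argparse.ArgumentParser(
        prog="scripts/process.py",
        description="Process input data and produce a summary report.",
        epilog=EXAMPLES,
        # Keep the line breaks in the examples instead of re-wrapping them.
        formatter_class=argparse.RawDescriptionHelpFormatter,
    )
    parser.add_argument("input_file", metavar="INPUT_FILE")
    parser.add_argument("--format", choices=["json", "csv", "table"], default="json",
                        help="Output format (default: %(default)s)")
    parser.add_argument("--output", metavar="FILE",
                        help="Write output to FILE instead of stdout")
    parser.add_argument("--verbose", action="store_true",
                        help="Print progress to stderr")
    return parser


build_parser().print_help()
```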

### Write helpful error messages

When an agent gets an error, the message directly shapes its next attempt. An opaque "Error: invalid input" wastes a turn. Instead, say what went wrong, what was expected, and what to try:

```
Error: --format must be one of: json, csv, table.
       Received: "xml"
```
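
One way to cover all three parts is to build the message in a single place. In this sketch, `format_error` is a hypothetical helper, and the "Did you mean" hint from `difflib` is an optional extra rather than something agents require.

```python
import difflib

FORMATS = ("json", "csv", "table")


def format_error(value: str) -> str:
    """Hypothetical helper: say what was expected, what arrived, and what to try."""
    lines = [
        f"Error: --format must be one of: {', '.join(FORMATS)}.",
        f'       Received: "{value}"',
    ]
    # Assumption: suggest the closest valid option when the input looks like a typo.
    close = difflib.get_close_matches(value, FORMATS, n=1)
    if close:
        lines.append(f'       Did you mean "{close[0]}"?')
    return "\n".join(lines)


print(format_error("jsn"))
```

Passing the string to `sys.exit(...)` prints it to stderr and exits with status 1.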

### Use structured output

Prefer structured formats — JSON, CSV, TSV — over free-form text. Structured formats can be consumed by both the agent and standard tools (`jq`, `cut`, `awk`), making your script composable in pipelines.

```
# Whitespace-aligned: hard to parse programmatically
NAME          STATUS    CREATED
my-service    running   2025-01-15

# Structured (JSON): unambiguous field boundaries
{"name": "my-service", "status": "running", "created": "2025-01-15"}
```

**Separate data from diagnostics:** send structured data to stdout and progress messages, warnings, and other diagnostics to stderr. This lets the agent capture clean, parseable output while still having access to diagnostic information when needed.
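
A minimal sketch of that split, assuming a hypothetical `report` function that emits one JSON object per line:

```python
import json
import sys


def report(services: list[dict]) -> None:
    """Hypothetical helper: data goes to stdout, diagnostics go to stderr."""
    print(f"Checking {len(services)} service(s)...", file=sys.stderr)
    for service in services:
        if service["status"] != "running":
            print(f"Warning: {service['name']} is not running", file=sys.stderr)
        # One object per line keeps the output easy to stream into jq.
        print(json.dumps(service))


report([{"name": "my-service", "status": "running", "created": "2025-01-15"}])
```

A pipe carries only stdout, so appending `| jq -r .status` to the command parses the records while the progress and warning lines still reach the agent on stderr.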

### Further considerations

* **Idempotency.** Agents may retry commands. "Create if not exists" is safer than "create and fail on duplicate."
* **Input constraints.** Reject ambiguous input with a clear error rather than guessing. Use enums and closed sets where possible.
* **Dry-run support.** For destructive or stateful operations, a `--dry-run` flag lets the agent preview what will happen.
* **Meaningful exit codes.** Use distinct exit codes for different failure types (not found, invalid arguments, auth failure) and document them in your `--help` output so the agent knows what each code means.
* **Safe defaults.** Consider whether destructive operations should require explicit confirmation flags (`--confirm`, `--force`) or other safeguards appropriate to the risk level.
* **Predictable output size.** Many agent harnesses automatically truncate tool output beyond a threshold (e.g., 10-30K characters), potentially losing critical information. If your script might produce large output, default to a summary or a reasonable limit, and support flags like `--offset` so the agent can request more information when needed. Alternatively, if output is large and not amenable to pagination, require agents to pass an `--output` flag that specifies either an output file or `-` to explicitly opt in to stdout.
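
Several of these considerations can be combined in one small interface. This is a sketch under assumptions: `scripts/items.py`, the `list` and `delete` subcommands, the `--limit` flag and its default of 50, the JSON field names, and exit code `3` are all hypothetical, and an in-memory set stands in for real state.

```python
import argparse
import json
import sys

EXIT_OK, EXIT_USAGE, EXIT_UNCONFIRMED = 0, 2, 3  # assumption: illustrative codes


def main(argv: list[str], store: set[str]) -> int:
    parser = argparse.ArgumentParser(
        prog="scripts/items.py",  # hypothetical script
        epilog="Exit codes: 0 success, 2 invalid arguments, 3 missing --confirm",
    )
    sub = parser.add_subparsers(dest="command", required=True)
    ls = sub.add_parser("list")
    ls.add_argument("--limit", type=int, default=50)  # bounded output by default
    ls.add_argument("--offset", type=int, default=0)
    rm = sub.add_parser("delete")
    rm.add_argument("name")
    rm.add_argument("--dry-run", action="store_true")
    rm.add_argument("--confirm", action="store_true")
    args = parser.parse_args(argv)  # argparse exits with status 2 on bad arguments

    if args.command == "list":
        if args.limit < 1 or args.offset < 0:
            print("Error: --limit must be >= 1 and --offset >= 0.", file=sys.stderr)
            return EXIT_USAGE
        names = sorted(store)  # stable order so offsets mean the same thing each call
        end = args.offset + args.limit
        print(json.dumps({
            "items": names[args.offset:end],
            "total": len(names),
            "next_offset": end if end < len(names) else None,
        }))
        return EXIT_OK

    exists = args.name in store
    if args.dry_run:
        print(json.dumps({"would_delete": exists}))  # preview only, no changes
        return EXIT_OK
    if not args.confirm:
        print("Error: delete requires --confirm (preview with --dry-run).", file=sys.stderr)
        return EXIT_UNCONFIRMED
    store.discard(args.name)  # idempotent: a retry on a missing name still succeeds
    print(json.dumps({"deleted": exists}))
    return EXIT_OK
```

Returning `next_offset` tells the agent both that more data exists and exactly how to request it, instead of leaving it to guess from truncated output.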